---
title: Choosing the right model
url: https://platform.claude.com/docs/en/about-claude/models/choosing-a-model
description: Choosing a Claude model means balancing capabilities, speed, and cost. This guide covers the questions to ask, two ways to pick a starting model, and how to test the choice.
---

## Establish key criteria

Before you choose a Claude model, weigh these factors:

* **Capabilities:** Which features and capabilities does your application need?
* **Speed:** How quickly does the model need to respond in your application? [Fast mode](https://platform.claude.com/docs/en/build-with-claude/fast-mode) delivers up to 2.5x higher output speed at premium pricing on [supported models](https://platform.claude.com/docs/en/build-with-claude/fast-mode#supported-models).
* **Cost:** What’s your budget for both development and production usage?
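
To put rough numbers on speed and cost before you run any tests, you can use a back-of-the-envelope estimate. The following is a minimal sketch: the function names, token rates, startup delay, and prices are all hypothetical placeholders, and it assumes that a faster output speed leaves the time to first token unchanged. Only the 2.5x upper bound comes from the fast mode description.

```python
def response_seconds(
    output_tokens: int, tokens_per_second: float, first_token_seconds: float
) -> float:
    """Estimate wall-clock time as a fixed startup delay plus generation time."""
    return first_token_seconds + output_tokens / tokens_per_second


def monthly_cost(
    requests: int,
    input_tokens: int,
    output_tokens: int,
    input_price: float,
    output_price: float,
) -> float:
    """Estimate monthly spend from per-request tokens and prices per million tokens."""
    per_request = input_tokens * input_price + output_tokens * output_price
    return requests * per_request / 1_000_000


# Assumption: hypothetical measurements. Replace them with your own.
FIRST_TOKEN_SECONDS = 1.0
STANDARD_TPS = 50.0
FAST_TPS = STANDARD_TPS * 2.5  # best case: the full 2.5x output speedup

for tokens in (50, 2000):
    standard = response_seconds(tokens, STANDARD_TPS, FIRST_TOKEN_SECONDS)
    fast = response_seconds(tokens, FAST_TPS, FIRST_TOKEN_SECONDS)
    print(f"{tokens} tokens: {standard:.1f}s -> {fast:.1f}s ({standard / fast:.2f}x)")
# 50 tokens: 2.0s -> 1.4s (1.43x)
# 2000 tokens: 41.0s -> 17.0s (2.41x)

# Assumption: placeholder prices of $1 (input) and $5 (output) per million tokens.
print(monthly_cost(100_000, 2_000, 500, input_price=1.0, output_price=5.0))  # 450.0
```

Under these assumptions, long responses gain the most from higher output speed, while short responses are dominated by the startup delay.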

[Several Claude models](https://platform.claude.com/docs/en/build-with-claude/effort#feature-availability) support an [effort](https://platform.claude.com/docs/en/build-with-claude/effort) parameter that trades intelligence for speed and cost. Tuning effort often works better than switching models. Start at your model’s [recommended effort level](https://platform.claude.com/docs/en/build-with-claude/effort#recommended-effort-levels), then adjust it based on your evals.
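
One way to automate that adjustment is to step down from the recommended level while your evals still pass, and step up if they fail. This is a sketch under stated assumptions: `tune_effort`, `run_evals`, and the scores are hypothetical, and the list of level names is an assumption that you should check against the levels your model supports.

```python
from typing import Callable, Optional

# Assumption: level names ordered from cheapest to most capable.
# Check which levels your model supports.
EFFORT_LEVELS = ["low", "medium", "high", "xhigh", "max"]


def tune_effort(
    start: str, target: float, run_evals: Callable[[str], float]
) -> Optional[str]:
    """Find an effort level near `start` whose eval score meets `target`."""
    i = EFFORT_LEVELS.index(start)
    if run_evals(EFFORT_LEVELS[i]) >= target:
        # The starting level passes: step down until the next level would fail.
        while i > 0 and run_evals(EFFORT_LEVELS[i - 1]) >= target:
            i -= 1
        return EFFORT_LEVELS[i]
    # The starting level fails: step up to the first level that passes.
    for level in EFFORT_LEVELS[i + 1:]:
        if run_evals(level) >= target:
            return level
    return None  # no level passes, so consider a different model


# Hypothetical eval scores standing in for a real eval run.
SCORES = {"low": 0.71, "medium": 0.86, "high": 0.91, "xhigh": 0.93, "max": 0.94}

print(tune_effort("high", 0.85, SCORES.__getitem__))  # medium
print(tune_effort("high", 0.92, SCORES.__getitem__))  # xhigh
print(tune_effort("high", 0.99, SCORES.__getitem__))  # None
```

A result of `None` suggests that effort alone doesn’t close the gap on this model.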

***

## Choose the best model to start with

You can take either of two general approaches to test which Claude model works best for your needs.

### Option 1: Start efficiency-first

For many applications, the best starting point is a faster, more cost-effective model such as Claude Haiku 5.5:

1. Implement with Claude Haiku 5.5.
2. Test your use case thoroughly.
3. Evaluate whether performance meets your requirements.
4. Upgrade only if your tests reveal specific capability gaps.
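
These steps can be sketched as a loop that moves to a more capable model only when it finds a named gap. In this minimal sketch, `efficiency_first`, the capability names, and the scores are hypothetical, and the upgrade order is an assumption based on the model selection matrix. The strings are display labels, not API model IDs.

```python
from typing import Callable, Optional

# Assumption: upgrade order from most efficient to most capable (display labels only).
LADDER = ["Claude Haiku 5.5", "Claude Sonnet 5.6", "Claude Opus 5.6", "Claude Fable 5.2"]


def efficiency_first(
    ladder: list[str],
    requirements: dict[str, float],
    evaluate: Callable[[str], dict[str, float]],
) -> tuple[Optional[str], dict[str, list[str]]]:
    """Return the first model with no gaps, plus the gaps found for each model tried."""
    history: dict[str, list[str]] = {}
    for model in ladder:
        scores = evaluate(model)
        # A gap is any capability that scores below its required minimum.
        gaps = [name for name, minimum in requirements.items() if scores[name] < minimum]
        history[model] = gaps
        if not gaps:
            return model, history
    return None, history


# Hypothetical scores standing in for your own test results.
SCORES = {
    "Claude Haiku 5.5": {"classification": 0.95, "multistep_reasoning": 0.70},
    "Claude Sonnet 5.6": {"classification": 0.96, "multistep_reasoning": 0.88},
    "Claude Opus 5.6": {"classification": 0.97, "multistep_reasoning": 0.93},
    "Claude Fable 5.2": {"classification": 0.97, "multistep_reasoning": 0.96},
}

chosen, gaps_by_model = efficiency_first(
    LADDER, {"classification": 0.90, "multistep_reasoning": 0.85}, SCORES.__getitem__
)
print(chosen)  # Claude Sonnet 5.6
print(gaps_by_model["Claude Haiku 5.5"])  # ['multistep_reasoning']
```

Recording the gaps for each model keeps a written reason for every upgrade.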

Starting efficiency-first speeds up iteration, lowers development costs, and is sufficient for many common applications. It’s best for:

* Initial prototyping and development
* Applications with tight latency requirements
* Cost-sensitive implementations
* High-volume, straightforward tasks

### Option 2: Start capability-first

For complex tasks where intelligence matters most, start with a highly capable model, then optimize for efficiency:

1. Implement with Claude Opus 5.6.
2. Optimize your prompts with the guidance in [Prompting Claude Opus 5.6](https://platform.claude.com/docs/en/build-with-claude/prompt-engineering/prompting-claude-opus-5-6).
3. Evaluate whether performance meets your requirements.
4. As you refine your workflow, try a lower [effort](https://platform.claude.com/docs/en/build-with-claude/effort) level or a more efficient model.
5. If your evals at `xhigh` or `max` effort still fall short on demanding reasoning or long-horizon agentic work, move to [Claude Fable 5.2](https://platform.claude.com/docs/en/models/fable-5-2/overview).
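
Steps 3 through 5 amount to a search over model and effort pairs. The following minimal sketch assumes prompt optimization is already done. The function name, the scores, and the order of the step-down list are hypothetical, and the model strings are display labels, not API model IDs.

```python
from typing import Callable, Optional

Config = tuple[str, str]  # (model label, effort level)

# `medium` is the recommended starting effort for Claude Opus 5.6.
BASELINE: Config = ("Claude Opus 5.6", "medium")
# Assumption: cheaper configurations, ordered from most to least expensive.
STEP_DOWN: list[Config] = [("Claude Opus 5.6", "low"), ("Claude Sonnet 5.6", "medium")]
# Raise effort first, and change models only after xhigh and max fall short.
STEP_UP: list[Config] = [
    ("Claude Opus 5.6", "high"),
    ("Claude Opus 5.6", "xhigh"),
    ("Claude Opus 5.6", "max"),
    ("Claude Fable 5.2", "high"),
]


def capability_first(target: float, score: Callable[[Config], float]) -> Optional[Config]:
    """Step down from the baseline while evals pass; step up if the baseline fails."""
    if score(BASELINE) >= target:
        best = BASELINE
        for config in STEP_DOWN:
            if score(config) < target:
                break  # stop at the first cheaper configuration that fails
            best = config
        return best
    return next((config for config in STEP_UP if score(config) >= target), None)


# Hypothetical eval scores standing in for your own results.
SCORES = {
    ("Claude Opus 5.6", "medium"): 0.88,
    ("Claude Opus 5.6", "low"): 0.86,
    ("Claude Sonnet 5.6", "medium"): 0.81,
    ("Claude Opus 5.6", "high"): 0.89,
    ("Claude Opus 5.6", "xhigh"): 0.90,
    ("Claude Opus 5.6", "max"): 0.91,
    ("Claude Fable 5.2", "high"): 0.95,
}

print(capability_first(0.85, SCORES.__getitem__))  # ('Claude Opus 5.6', 'low')
print(capability_first(0.93, SCORES.__getitem__))  # ('Claude Fable 5.2', 'high')
```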

Starting capability-first is best for:

* Complex reasoning tasks
* Scientific or mathematical applications
* Tasks requiring nuanced understanding
* Applications where accuracy outweighs cost considerations
* Advanced coding and high-autonomy agentic work

The following models suit this approach:

* **Claude Opus 5.6** (`claude-opus-5-6`) is built for long-running agentic coding and knowledge work.
* **Claude Fable 5.2** (`claude-fable-5-2`) is Anthropic’s most capable model open to all customers. It’s built for demanding reasoning and long-horizon agentic work.
* **Claude Mythos 5.2** (`claude-mythos-5-2`) has the same capabilities as Claude Fable 5.2. It’s available only to organizations verified through Anthropic’s verification programs, such as the [Cyber Verification Program](https://support.claude.com/en/articles/14604842).

All three models have [adaptive thinking](https://platform.claude.com/docs/en/build-with-claude/thinking) always on. For their context windows, output limits, and prices, see the [All models](https://platform.claude.com/docs/en/models/overview#all-models) table.

Before you move existing code to one of these models, check [Migration guides](https://platform.claude.com/docs/en/about-claude/models/migration-guide) for that model’s breaking changes. If your organization has a zero data retention (ZDR) arrangement, also check the model’s [data retention requirements](https://platform.claude.com/docs/en/manage-claude/api-and-data-retention#model-specific-data-retention-requirements) before you use it.

## Model selection matrix

Most workloads start with Claude Opus 5.6.

| When you need... | Consider starting with... | Example use cases |
| ----- | ----- | ----- |
| The highest available capability | Claude Fable 5.2 | Agent sessions that run for hours, multistep deep research, analysis carried through to a finished document, spreadsheet, or deck |
| Complex agentic coding and enterprise work | Claude Opus 5.6 | Multihour autonomous coding agents, large-scale refactoring, complex systems engineering, vision-heavy workflows, computer use |
| Speed and capability for well-scoped coding, agent, and enterprise workloads | Claude Sonnet 5.6 | Bug fixes, targeted code generation, data analysis, content creation, visual understanding, agentic tool use |
| The lowest latency and price | Claude Haiku 5.5 | Real-time applications, high-volume intelligent processing, cost-sensitive deployments needing strong reasoning, subagent tasks |
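
If your application handles several kinds of work, you can keep the matrix in one place as a lookup table. This is a minimal sketch: `Need` and `starting_model` are hypothetical names, and the values are display labels that you would replace with API model IDs.

```python
from enum import Enum, auto
from typing import Optional


class Need(Enum):
    """Hypothetical labels for the rows of the model selection matrix."""

    HIGHEST_CAPABILITY = auto()
    COMPLEX_AGENTIC_WORK = auto()
    WELL_SCOPED_WORK = auto()
    LOWEST_LATENCY_AND_PRICE = auto()


# Display labels from the matrix, not API model IDs.
STARTING_MODEL = {
    Need.HIGHEST_CAPABILITY: "Claude Fable 5.2",
    Need.COMPLEX_AGENTIC_WORK: "Claude Opus 5.6",
    Need.WELL_SCOPED_WORK: "Claude Sonnet 5.6",
    Need.LOWEST_LATENCY_AND_PRICE: "Claude Haiku 5.5",
}
DEFAULT_MODEL = "Claude Opus 5.6"  # where most workloads start


def starting_model(need: Optional[Need] = None) -> str:
    """Return the suggested starting model, or the default when no need is given."""
    return DEFAULT_MODEL if need is None else STARTING_MODEL[need]


print(starting_model(Need.WELL_SCOPED_WORK))  # Claude Sonnet 5.6
print(starting_model())  # Claude Opus 5.6
```

Treat the result as a starting point for your evals rather than a final choice.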

***

## Decide whether to upgrade or change models

To decide whether to upgrade or change models:

1. [Create benchmark tests](https://platform.claude.com/docs/en/test-and-evaluate/develop-tests) specific to your use case. Building a good evaluation set is the most important step in this process.

2. Test with your actual prompts and data.

3. Compare performance across models for:

   * Accuracy of responses
   * Response quality
   * Handling of edge cases

4. Weigh performance and cost tradeoffs.
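
A small harness can tie these four steps together. The following is a minimal sketch, assuming exact-match grading: every class, function, test case, model name, answer, and cost in it is hypothetical, and `fake_call` stands in for a real API request.

```python
from dataclasses import dataclass
from typing import Callable, Optional


@dataclass(frozen=True)
class Case:
    prompt: str
    expected: str
    edge: bool = False  # marks the case as an edge case


@dataclass(frozen=True)
class Report:
    model: str
    accuracy: float
    edge_accuracy: float
    cost: float


def benchmark(
    model: str, cases: list[Case], call: Callable[[str, str], tuple[str, float]]
) -> Report:
    """Run every case and collect overall accuracy, edge-case accuracy, and total cost."""
    hits, edge_hits, cost = 0, 0, 0.0
    for case in cases:
        answer, call_cost = call(model, case.prompt)
        correct = answer.strip() == case.expected  # assumption: exact-match grading
        hits += correct
        edge_hits += correct and case.edge
        cost += call_cost
    edge_total = sum(case.edge for case in cases)
    edge_accuracy = edge_hits / edge_total if edge_total else 1.0
    return Report(model, hits / len(cases), edge_accuracy, cost)


def cheapest_passing(
    reports: list[Report], min_accuracy: float, min_edge_accuracy: float
) -> Optional[Report]:
    """Return the lowest-cost report that clears both thresholds, if any."""
    passing = [
        r for r in reports
        if r.accuracy >= min_accuracy and r.edge_accuracy >= min_edge_accuracy
    ]
    return min(passing, key=lambda r: r.cost, default=None)


# Hypothetical support-ticket cases. Use your actual prompts and data.
CASES = [
    Case("refund request", "billing"),
    Case("app crashes on login", "bug"),
    Case("charged twice after a crash", "billing", edge=True),
    Case("thanks, all fixed", "none", edge=True),
]
# Hypothetical canned answers (in case order) and per-call costs.
ANSWERS = {
    "model-a": ["billing", "bug", "bug", "none"],
    "model-b": ["billing", "bug", "billing", "none"],
}
COST_PER_CALL = {"model-a": 1.0, "model-b": 3.0}


def fake_call(model: str, prompt: str) -> tuple[str, float]:
    """Look up a canned answer instead of calling a real model."""
    index = [case.prompt for case in CASES].index(prompt)
    return ANSWERS[model][index], COST_PER_CALL[model]


reports = [benchmark(model, CASES, fake_call) for model in ANSWERS]
print(cheapest_passing(reports, 0.7, 0.5).model)  # model-a
print(cheapest_passing(reports, 0.9, 0.9).model)  # model-b
```

Exact matching covers accuracy and edge cases only. Response quality usually needs a separate grader, such as a rubric, added as another field on the report.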

## Combine models

Multimodel strategies pair a lower-cost model with a frontier model so that most tokens are billed at the lower rate. The two common patterns are an executor that escalates hard decisions to an advisor, and an orchestrator that delegates bulk work to lower-cost workers. See [Optimizing for cost and intelligence](https://platform.claude.com/docs/en/about-claude/models/optimizing-for-cost-and-intelligence) for both strategies, measured examples, and implementation options.
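
The following sketch shows the control flow of both patterns and why the blended cost drops. It is an illustration under stated assumptions, not the implementation from that guide: the function names, token counts, and prices are hypothetical, each tier uses a single price for input and output tokens, and `call` only records usage instead of contacting a model.

```python
from collections import Counter

# Assumption: placeholder prices per million tokens, one flat price per tier.
PRICE_PER_MTOK = {"low_cost": 1.0, "frontier": 10.0}


def call(tier: str, task: str, tokens: int, ledger: Counter) -> str:
    """Hypothetical model call: record token usage and return a stub result."""
    ledger[tier] += tokens
    return f"{tier}:{task}"


def executor_with_advisor(steps: list[tuple[str, bool]], ledger: Counter) -> list[str]:
    """The low-cost executor runs every step and consults the advisor on hard ones."""
    results = []
    for step, is_hard in steps:
        task = step
        if is_hard:
            advice = call("frontier", f"advise on {step}", 2_000, ledger)
            task = f"{step} using {advice}"
        results.append(call("low_cost", task, 10_000, ledger))
    return results


def orchestrator_with_workers(subtasks: list[str], ledger: Counter) -> str:
    """The frontier model plans and merges; low-cost workers handle each subtask."""
    call("frontier", "plan", 5_000, ledger)
    outputs = [call("low_cost", subtask, 10_000, ledger) for subtask in subtasks]
    return call("frontier", f"merge {len(outputs)} results", 5_000, ledger)


def blended_cost(ledger: Counter) -> float:
    """Bill each tier's tokens at that tier's price."""
    return sum(n * PRICE_PER_MTOK[tier] for tier, n in ledger.items()) / 1_000_000


def frontier_only_cost(ledger: Counter) -> float:
    """Bill the same token total entirely at the frontier price, for comparison."""
    return sum(ledger.values()) * PRICE_PER_MTOK["frontier"] / 1_000_000


advisor_ledger: Counter = Counter()
executor_with_advisor([(f"step {i}", i in (3, 7)) for i in range(10)], advisor_ledger)
print(f"{blended_cost(advisor_ledger):.2f} vs {frontier_only_cost(advisor_ledger):.2f}")
# 0.14 vs 1.04

worker_ledger: Counter = Counter()
orchestrator_with_workers([f"subtask {i}" for i in range(10)], worker_ledger)
print(f"{blended_cost(worker_ledger):.2f} vs {frontier_only_cost(worker_ledger):.2f}")
# 0.20 vs 1.10
```

The comparison assumes a frontier-only run would use the same number of tokens, which may not hold for your workload, so measure both setups before you commit.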

## Next steps

<CardGroup cols={2}>
  <Card title="Model comparison chart" icon="settings" href="https://platform.claude.com/docs/en/models/overview">
    See detailed specifications and pricing for the latest Claude models
  </Card>

  <Card title="What’s new in Claude Fable 5.2" icon="sparkle" href="https://platform.claude.com/docs/en/models/fable-5-2/whats-new-fable-5-2">
    The latest Fable model: breaking changes, feature support, and pricing
  </Card>

  <Card title="What’s new in Claude Opus 5.6" icon="sparkle" href="https://platform.claude.com/docs/en/models/opus-5-6/whats-new-opus-5-6">
    The latest Opus model: breaking changes, behavior differences, and feature support
  </Card>

  <Card title="What’s new in Claude Sonnet 5.6" icon="sparkle" href="https://platform.claude.com/docs/en/models/sonnet-5-6/whats-new-sonnet-5-6">
    The latest Sonnet model: breaking changes, behavior differences, and feature support
  </Card>

  <Card title="What’s new in Claude Haiku 5.5" icon="sparkle" href="https://platform.claude.com/docs/en/models/haiku-5-5/whats-new-haiku-5-5">
    The latest Haiku model: breaking changes, new features, and behavior differences
  </Card>

  <Card title="Start building" icon="code" href="https://platform.claude.com/docs/en/get-started">
    Get started with your first API call
  </Card>
</CardGroup>