---
title: Migration guides
url: https://platform.claude.com/docs/en/about-claude/models/migration-guide
description: Guides for migrating to the latest Claude models from previous Claude versions
---

* [Claude Fable 5.2 and Claude Mythos 5.2 migration guide](https://platform.claude.com/docs/en/models/fable-5-2/migration-guide)
* [Claude Opus 5.6 migration guide](https://platform.claude.com/docs/en/models/opus-5-6/migration-guide)
* [Claude Sonnet 5.6 migration guide](https://platform.claude.com/docs/en/models/sonnet-5-6/migration-guide)
* [Claude Haiku 5.5 migration guide](https://platform.claude.com/docs/en/models/haiku-5-5/migration-guide)

## Get help

* Check the [API overview](https://platform.claude.com/docs/en/api/overview) for detailed specifications.
* Review the [Models overview](https://platform.claude.com/docs/en/models/overview) for performance comparisons.
* Read the [Claude Platform release notes](https://platform.claude.com/docs/en/release-notes/overview) for API updates.
* Contact support if you encounter any issues during migration.