---
title: Model IDs and versioning
url: https://platform.claude.com/docs/en/about-claude/models/model-ids-and-versions
description: How Claude model IDs are structured and versioned, including the dateless format introduced with the Claude 4.6 generation and what it means for stability.
---

Each Claude model ID identifies a pinned version of the model. When you use a model ID in an API request, the underlying model remains constant for the lifetime of that ID. This guarantee covers model IDs, not the convenience aliases that the Claude API accepts for some earlier models (see [Before the 4.6 generation](https://platform.claude.com/docs/en/about-claude/models/model-ids-and-versions#before-the-4-6-generation)).

## Model ID format

Claude model IDs follow a versioned naming scheme. The exact format depends on the model generation and on the platform you call.

### The 4.6 generation and later

Starting with the Claude 4.6 generation, model IDs use a dateless format:

```text wrap
claude-{name}-{major}[-{minor}]
```

The brackets mark the minor segment as optional. Major-version releases such as Claude Sonnet 5 and Claude Opus 5 omit it.

For example: `claude-sonnet-4-6`, `claude-sonnet-5`, `claude-opus-4-6`, `claude-opus-4-7`, `claude-opus-4-8`, and `claude-opus-5`
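
The following minimal sketch shows how the optional minor segment affects the final string. The `dateless_model_id` helper is hypothetical and is not part of any SDK.

```python
from typing import Optional


def dateless_model_id(name: str, major: int, minor: Optional[int] = None) -> str:
    """Hypothetical helper: build claude-{name}-{major}[-{minor}]."""
    model_id = f"claude-{name}-{major}"
    # Major-version releases omit the minor segment entirely.
    if minor is not None:
        model_id += f"-{minor}"
    return model_id


print(dateless_model_id("sonnet", 4, 6))  # claude-sonnet-4-6
print(dateless_model_id("opus", 5))  # claude-opus-5
```

The helper only formats a string. A well-formed ID is not necessarily a released model, so check the result against the current model list.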

On Amazon Bedrock, the corresponding format is:

```text wrap
anthropic.claude-{name}-{major}[-{minor}]
```

For example: `anthropic.claude-sonnet-4-6`, `anthropic.claude-sonnet-5`, `anthropic.claude-opus-4-7`, `anthropic.claude-opus-4-8`, and `anthropic.claude-opus-5`

Claude Opus 4.6 is the last model whose Bedrock ID includes the `-v1` suffix (`anthropic.claude-opus-4-6-v1`). Anthropic dropped the suffix starting with Claude Sonnet 4.6.

On the `bedrock-runtime` endpoint, pass an inference profile ID: the base model ID with a prefix such as `global.` or `us.`, for example `global.anthropic.claude-opus-5-5`. For each model’s prefixes, see the [API model IDs](https://platform.claude.com/docs/en/build-with-claude/claude-on-amazon-bedrock-legacy#api-model-ids) section of Claude on Amazon Bedrock (`bedrock-runtime`).
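
These Bedrock rules (the `anthropic.` prefix, the `-v1` exception, and the inference profile prefix) can be combined as in this minimal sketch. The `bedrock_model_id` helper is hypothetical, and it assumes Claude Opus 4.6 is the only dateless ID that keeps `-v1`.

```python
from typing import Optional

# Assumption: Claude Opus 4.6 is the only dateless ID with a -v1 suffix on Bedrock.
V1_SUFFIX_IDS = {"claude-opus-4-6"}


def bedrock_model_id(api_id: str, profile: Optional[str] = None) -> str:
    """Hypothetical helper: map a dateless Claude API ID to its Bedrock form."""
    base_id = f"anthropic.{api_id}"
    if api_id in V1_SUFFIX_IDS:
        base_id += "-v1"
    # An inference profile ID is the base ID with a prefix such as "global" or "us".
    return f"{profile}.{base_id}" if profile else base_id


print(bedrock_model_id("claude-opus-4-6"))  # anthropic.claude-opus-4-6-v1
print(bedrock_model_id("claude-opus-5-5", "global"))  # global.anthropic.claude-opus-5-5
```

The helper does not check whether a model supports the prefix you pass.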

On [Claude Models on Google Cloud (Anthropic managed)](https://platform.claude.com/docs/en/build-with-claude/claude-models-on-google-cloud/anthropic-managed) and [Claude Models on Google Cloud (Google managed)](https://platform.claude.com/docs/en/build-with-claude/claude-models-on-google-cloud/google-managed), the format matches the Claude API.

### Before the 4.6 generation

Models before the 4.6 generation include a snapshot date in the ID:

```text wrap
claude-{name}-{major}-{minor}-{YYYYMMDD}
```

For example: `claude-haiku-4-5-20251001`

On the Claude API, the Claude 4.5 models also have shorter aliases, such as `claude-haiku-4-5`. Each alias points to the most recent dated snapshot for its minor version.
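
The following minimal sketch models that rule locally to show why an alias is not pinned: its target changes when a newer snapshot appears. It does not describe how the Claude API resolves aliases internally. The `latest_snapshot` helper and the `claude-example-*` IDs are hypothetical.

```python
import re


def latest_snapshot(alias: str, dated_ids: list) -> str:
    """Hypothetical helper: pick the newest dated snapshot for an alias."""
    pattern = re.compile(re.escape(alias) + r"-\d{8}")
    matches = [model_id for model_id in dated_ids if pattern.fullmatch(model_id)]
    if not matches:
        raise LookupError(f"no dated snapshot found for {alias}")
    # All matches share a prefix, and YYYYMMDD sorts chronologically as text.
    return max(matches)


# Hypothetical IDs, not real models.
snapshots = ["claude-example-4-5-20250101"]
print(latest_snapshot("claude-example-4-5", snapshots))  # claude-example-4-5-20250101

snapshots.append("claude-example-4-5-20250601")
print(latest_snapshot("claude-example-4-5", snapshots))  # claude-example-4-5-20250601
```

To keep the model constant, use the dated ID rather than the alias.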

On Amazon Bedrock (`bedrock-runtime`), dated IDs use the format:

```text wrap
anthropic.claude-{name}-{major}-{minor}-{YYYYMMDD}-v1:0
```

For example: `anthropic.claude-haiku-4-5-20251001-v1:0`

To call these models, add an inference profile prefix, such as `global.` or `us.`, to the ID. For details, see [API model IDs](https://platform.claude.com/docs/en/build-with-claude/claude-on-amazon-bedrock-legacy#api-model-ids) on the Amazon Bedrock (`bedrock-runtime`) page.
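
A minimal sketch of the full `bedrock-runtime` ID for a dated model follows. The `dated_profile_id` helper is hypothetical, and it assumes the model supports the inference profile prefix you pass.

```python
import re

# Matches claude-{name}-{major}-{minor}-{YYYYMMDD}.
DATED_ID = re.compile(r"claude-[a-z]+-\d+-\d+-\d{8}")


def dated_profile_id(api_id: str, profile: str) -> str:
    """Hypothetical helper: build an inference profile ID from a dated ID."""
    # Reject aliases and dateless IDs, which do not use this format.
    if not DATED_ID.fullmatch(api_id):
        raise ValueError(f"expected a dated model ID, got {api_id}")
    # Assumption: the model is available under this profile prefix.
    return f"{profile}.anthropic.{api_id}-v1:0"


print(dated_profile_id("claude-haiku-4-5-20251001", "global"))
# global.anthropic.claude-haiku-4-5-20251001-v1:0
```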

On [Claude Models on Google Cloud (Anthropic managed)](https://platform.claude.com/docs/en/build-with-claude/claude-models-on-google-cloud/anthropic-managed#api-model-ids), the format matches the Claude API.

On Claude Models on Google Cloud (Google managed), an `@` replaces the hyphen before the date:

```text wrap
claude-{name}-{major}-{minor}@{YYYYMMDD}
```

For example: `claude-haiku-4-5@20251001`
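
Converting a Claude API ID to this format means swapping only the last separator, as in this minimal sketch. The `google_managed_id` helper is hypothetical, and it assumes that a final segment of eight digits is always the snapshot date.

```python
def google_managed_id(api_id: str) -> str:
    """Hypothetical helper: map a Claude API ID to the Google managed format."""
    base, _, last_segment = api_id.rpartition("-")
    # Assumption: an eight-digit final segment is the YYYYMMDD snapshot date.
    if len(last_segment) == 8 and last_segment.isdigit():
        return f"{base}@{last_segment}"
    # IDs from the 4.6 generation and later match the Claude API format.
    return api_id


print(google_managed_id("claude-haiku-4-5-20251001"))  # claude-haiku-4-5@20251001
print(google_managed_id("claude-sonnet-4-6"))  # claude-sonnet-4-6
```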

[Amazon Bedrock (`bedrock-mantle`)](https://platform.claude.com/docs/en/build-with-claude/claude-in-amazon-bedrock#supported-models), [Claude Platform on AWS](https://platform.claude.com/docs/en/build-with-claude/claude-platform-on-aws#available-models), and [Microsoft Foundry](https://platform.claude.com/docs/en/build-with-claude/claude-in-microsoft-foundry#api-model-ids-and-deployments) list these models by an ID without the date. Each link opens that platform’s model table, which has the ID to use.

## Dateless IDs are pinned snapshots

A common misconception is that dateless model IDs such as `claude-sonnet-4-6` behave as evergreen pointers that route to the latest or best-performing version. That is not the case.

For the 4.6 generation and later, the dateless ID is the canonical model ID for that release. It maps to a single, fixed model snapshot. Anthropic does not update the weights or configuration of an existing model ID. When an updated version is available, it ships under a new model ID.

An ID from the 4.6 generation or later, such as `claude-sonnet-4-6`, looks like the aliases in [Before the 4.6 generation](https://platform.claude.com/docs/en/about-claude/models/model-ids-and-versions#before-the-4-6-generation). However, it is not an alias. It is the snapshot.
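
Because the two forms look alike, the version number is what tells them apart. The following minimal sketch checks whether a Claude API model string is pinned. The `is_pinned` helper is hypothetical, and it assumes Claude API formats only, with minor versions of one or two digits.

```python
import re

# Assumption: the minor segment has one or two digits, so it cannot match a date.
MODEL_ID = re.compile(
    r"claude-[a-z]+-(?P<major>\d+)(?:-(?P<minor>\d{1,2}))?(?:-(?P<date>\d{8}))?"
)


def is_pinned(model_id: str) -> bool:
    """Hypothetical helper: True for a fixed snapshot, False for an alias."""
    match = MODEL_ID.fullmatch(model_id)
    if match is None:
        raise ValueError(f"unrecognized model ID: {model_id}")
    # A dated ID always names one snapshot.
    if match["date"]:
        return True
    # A dateless ID is a snapshot only from the 4.6 generation onward.
    version = (int(match["major"]), int(match["minor"] or 0))
    return version >= (4, 6)


print(is_pinned("claude-sonnet-4-6"))  # True
print(is_pinned("claude-haiku-4-5"))  # False
print(is_pinned("claude-haiku-4-5-20251001"))  # True
```

A check like this could run at startup to flag aliases in a production configuration.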

Every model ID, whether dated or dateless, has its own deprecation and retirement schedule.

## Model weights versus serving infrastructure

Model weights are fixed for a given ID, but the serving infrastructure around the model can change over time. This infrastructure includes components such as the request router, safety classifiers, and sampling logic.

Occasionally, infrastructure updates produce minor differences in observable behavior even when the model ID and weights have not changed. If you notice unexpected behavioral differences on a previously stable model ID, an infrastructure update is the most likely cause.
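
One way to apply this reasoning is to record the model ID with each evaluation run and rule out an ID change first. The following minimal sketch assumes pinned IDs and identical prompts and request parameters across runs. The `EvalRun` type, the `explain_change` helper, the tolerance, and the scores are all hypothetical.

```python
from dataclasses import dataclass


@dataclass(frozen=True)
class EvalRun:
    """Hypothetical record of one run over a fixed evaluation set."""

    model_id: str
    passed: int
    total: int

    @property
    def pass_rate(self) -> float:
        return self.passed / self.total


def explain_change(baseline: EvalRun, current: EvalRun, tolerance: float = 0.05) -> str:
    """Hypothetical triage. Assumes pinned IDs and unchanged prompts and parameters."""
    # A different ID means a different snapshot, so check that first.
    if baseline.model_id != current.model_id:
        return "model ID changed"
    # The tolerance is an assumed allowance for normal sampling variation.
    if abs(current.pass_rate - baseline.pass_rate) <= tolerance:
        return "within tolerance"
    return "same model ID: consider serving infrastructure"


# Made-up scores for illustration only.
baseline = EvalRun("claude-sonnet-4-6", passed=95, total=100)
current = EvalRun("claude-sonnet-4-6", passed=85, total=100)
print(explain_change(baseline, current))  # same model ID: consider serving infrastructure
```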

## Current model IDs

For the current model IDs on every platform, see [Models overview](https://platform.claude.com/docs/en/models/overview).